---
title: Set up OpenTelemetry with the Anthropic SDK
url: https://platform.claude.com/docs/en/manage-claude/opentelemetry/sdk
description: Trace the Anthropic SDK's requests and tool uses, and send the spans to your observability platform.
featureMetadata:
  topic:
    title: OpenTelemetry
    url: https://platform.claude.com/docs/en/manage-claude/opentelemetry
  status: stable
  supportedModels:
    - claude-fable-5-2
    - claude-mythos-5-2
    - claude-fable-5-1
    - claude-mythos-5-1
    - claude-fable-5
    - claude-mythos-5
    - claude-mythos-preview
    - claude-opus-5-6
    - claude-opus-5-5
    - claude-opus-5
    - claude-sonnet-5-6
    - claude-sonnet-5-5
    - claude-sonnet-5
    - claude-haiku-5-5
    - claude-haiku-4-5-20251001
    - claude-opus-4-8
    - claude-opus-4-7
    - claude-opus-4-6
    - claude-sonnet-4-6
    - claude-opus-4-5-20251101
  supportedPlatforms:
    Claude API: stable
    Amazon Bedrock: stable
    Amazon Bedrock (bedrock-runtime): stable
    Claude Platform on AWS: stable
    Claude Models on Google Cloud (Anthropic managed): stable
    Claude Models on Google Cloud (Google managed): stable
    Microsoft Foundry: stable
---

With OpenTelemetry, the Anthropic SDK can emit a span for each request that it sends and each tool use that the [tool runner](https://platform.claude.com/docs/en/agents-and-tools/tool-use/tool-runner) runs. You can view these spans in your observability platform, nested in your own traces.

The SDK emits spans in your application. Your application’s OpenTelemetry exporter sends them to your observability platform.

## 1. Install the SDK

Install or upgrade to the latest version of the Anthropic SDK:

<Tabs>
  <Tab title="Python">
    ```bash
    pip install --upgrade anthropic
    ```

    If your application doesn’t use the OpenTelemetry SDK yet, install it with a console exporter, which you use in the next step to print spans:

    ```bash
    pip install opentelemetry-sdk
    ```
  </Tab>

  <Tab title="TypeScript">
    ```bash
    npm install @anthropic-ai/sdk@latest
    ```

    If your application doesn’t use the OpenTelemetry SDK yet, install it with a console exporter, which you use in the next step to print spans:

    ```bash
    npm install @opentelemetry/api @opentelemetry/sdk-trace @opentelemetry/context-async-hooks @opentelemetry/core
    ```
  </Tab>

  <Tab title="C#">
    ```bash
    dotnet add package Anthropic
    ```

    If your application doesn’t use the OpenTelemetry SDK yet, install it with a console exporter, which you use in the next step to print spans:

    ```bash
    dotnet add package OpenTelemetry.Exporter.Console
    ```
  </Tab>

  <Tab title="Go">
    ```bash
    go get github.com/anthropics/anthropic-sdk-go/v2@latest
    ```

    If your application doesn’t use the OpenTelemetry SDK yet, install it with a console exporter, which you use in the next step to print spans:

    ```bash
    go get go.opentelemetry.io/otel/sdk go.opentelemetry.io/otel/exporters/stdout/stdouttrace
    ```
  </Tab>

  <Tab title="Java">
    Add the Anthropic SDK to your dependencies, or update it to at least the following version if your build file already declares it:

    <Tabs>
      <Tab title="Gradle">
        ```kotlin
        implementation("com.anthropic:anthropic-java:3.27.0")
        ```
      </Tab>

      <Tab title="Maven">
        ```xml
        <dependency>
            <groupId>com.anthropic</groupId>
            <artifactId>anthropic-java</artifactId>
            <version>3.27.0</version>
        </dependency>
        ```
      </Tab>
    </Tabs>

    If your application doesn’t use the OpenTelemetry SDK yet, install it with a console exporter, which you use in the next step to print spans. Add `io.opentelemetry:opentelemetry-sdk` and `io.opentelemetry:opentelemetry-exporter-logging` to your build, both at the latest version on [Maven Central](https://central.sonatype.com/artifact/io.opentelemetry/opentelemetry-sdk).
  </Tab>

  <Tab title="PHP">
    ```bash
    composer require "anthropic-ai/sdk" "guzzlehttp/guzzle:^7"
    ```

    If your application doesn’t use the OpenTelemetry SDK yet, install it with a console exporter, which you use in the next step to print spans:

    ```bash
    composer require open-telemetry/sdk
    ```
  </Tab>

  <Tab title="Ruby">
    If your `Gemfile` doesn’t list `anthropic` yet, add the gem:

    ```bash
    bundle add anthropic
    ```

    If your `Gemfile` already lists `anthropic`, update the gem:

    ```bash
    bundle update anthropic
    ```

    If your application doesn’t use the OpenTelemetry SDK yet, install it with a console exporter, which you use in the next step to print spans:

    ```bash
    bundle add opentelemetry-sdk
    ```
  </Tab>

  <Tab title="Rust">
    ```bash
    cargo add anthropic --features opentelemetry-0_33
    ```

    If your application doesn’t use the OpenTelemetry SDK yet, install it with a console exporter, which you use in the next step to print spans. The crate versions must match the version in the feature’s name (0.33 for `opentelemetry-0_33`):

    ```bash
    cargo add opentelemetry@0.33 opentelemetry_sdk@0.33 opentelemetry-stdout@0.33
    ```
  </Tab>
</Tabs>

## 2. Register a tracer provider

A *tracer provider* is the OpenTelemetry object that creates spans and passes them to your exporter. The SDK uses the tracer provider that your application registers, so you don’t need to change your SDK calls. Register the provider before the first call that you want to trace.

The following example registers a tracer provider that prints each span to the console and then makes one call. Use it to see spans before you connect an observability platform:

<CodeGroup exclude="shell">
  ```python Python
  from anthropic import Anthropic
  from opentelemetry import trace
  from opentelemetry.sdk.trace import TracerProvider
  from opentelemetry.sdk.trace.export import ConsoleSpanExporter, SimpleSpanProcessor

  # Register a tracer provider that prints each span to the console.
  provider = TracerProvider()
  provider.add_span_processor(SimpleSpanProcessor(ConsoleSpanExporter()))
  trace.set_tracer_provider(provider)

  client = Anthropic()

  message = client.messages.create(
      model="claude-opus-5-6",
      max_tokens=1024,
      messages=[{"role": "user", "content": "Hello, Claude"}],
  )
  print(message.content)
  ```

  ```typescript TypeScript
  import Anthropic from "@anthropic-ai/sdk";
  import { context, propagation, trace } from "@opentelemetry/api";
  import { AsyncLocalStorageContextManager } from "@opentelemetry/context-async-hooks";
  import {
    CompositePropagator,
    W3CBaggagePropagator,
    W3CTraceContextPropagator
  } from "@opentelemetry/core";
  import {
    ConsoleSpanExporter,
    SimpleSpanProcessor,
    TracerProvider
  } from "@opentelemetry/sdk-trace";

  // Register a tracer provider that prints each span to the console.
  const provider = new TracerProvider({
    spanProcessors: [new SimpleSpanProcessor({ exporter: new ConsoleSpanExporter() })]
  });
  trace.setGlobalTracerProvider(provider);
  // Register a context manager, which lets the SDK spans nest under your spans.
  context.setGlobalContextManager(new AsyncLocalStorageContextManager());
  // TracerProvider doesn't register a propagator, so register the W3C trace context
  // and baggage propagators, which the SDK uses to send both to the API.
  propagation.setGlobalPropagator(
    new CompositePropagator({
      propagators: [new W3CTraceContextPropagator(), new W3CBaggagePropagator()]
    })
  );

  const client = new Anthropic();

  const message = await client.messages.create({
    model: "claude-opus-5-6",
    max_tokens: 1024,
    messages: [{ role: "user", content: "Hello, Claude" }]
  });
  console.log(message.content);
  ```

  ```csharp C#
  using Anthropic;
  using Anthropic.Models.Messages;
  using OpenTelemetry;
  using OpenTelemetry.Trace;

  // Register a tracer provider that prints each span to the console.
  using var tracerProvider = Sdk.CreateTracerProviderBuilder()
      .AddSource("com.anthropic.sdk.csharp*")
      .AddConsoleExporter()
      .Build();

  AnthropicClient client = new();

  var message = await client.Messages.Create(new MessageCreateParams
  {
      Model = Model.ClaudeOpus5_6,
      MaxTokens = 1024,
      Messages = [new UserMessageParam { Content = "Hello, Claude" }],
  });
  Console.WriteLine(message);
  ```

  ```go Go
  package main

  import (
  	"context"
  	"fmt"

  	"github.com/anthropics/anthropic-sdk-go/v2"
  	"go.opentelemetry.io/otel"
  	"go.opentelemetry.io/otel/exporters/stdout/stdouttrace"
  	"go.opentelemetry.io/otel/propagation"
  	sdktrace "go.opentelemetry.io/otel/sdk/trace"
  )

  func main() {
  	ctx := context.Background()

  	// Register a tracer provider that prints each span to the console.
  	exporter, err := stdouttrace.New(stdouttrace.WithPrettyPrint())
  	if err != nil {
  		panic(err)
  	}
  	provider := sdktrace.NewTracerProvider(sdktrace.WithSyncer(exporter))
  	defer provider.Shutdown(ctx)
  	otel.SetTracerProvider(provider)
  	// OpenTelemetry for Go doesn't register a propagator by default, so
  	// register the W3C trace context and baggage propagators.
  	otel.SetTextMapPropagator(propagation.NewCompositeTextMapPropagator(propagation.TraceContext{}, propagation.Baggage{}))

  	client := anthropic.NewClient()

  	message, err := client.Messages.New(ctx, anthropic.MessageNewParams{
  		Model:     anthropic.ModelClaudeOpus5_6,
  		MaxTokens: 1024,
  		Messages: []anthropic.MessageParam{
  			anthropic.NewUserMessage(anthropic.NewTextBlock("Hello, Claude")),
  		},
  	})
  	if err != nil {
  		panic(err)
  	}
  	fmt.Println(message.Content)
  }
  ```

  ```java Java
  import com.anthropic.client.okhttp.AnthropicOkHttpClient;
  import com.anthropic.models.messages.MessageCreateParams;
  import com.anthropic.models.messages.Model;
  import io.opentelemetry.api.baggage.propagation.W3CBaggagePropagator;
  import io.opentelemetry.api.trace.propagation.W3CTraceContextPropagator;
  import io.opentelemetry.context.propagation.ContextPropagators;
  import io.opentelemetry.context.propagation.TextMapPropagator;
  import io.opentelemetry.exporter.logging.LoggingSpanExporter;
  import io.opentelemetry.sdk.OpenTelemetrySdk;
  import io.opentelemetry.sdk.trace.SdkTracerProvider;
  import io.opentelemetry.sdk.trace.export.SimpleSpanProcessor;

  void main() {
      // Register a tracer provider that writes each span to the log.
      var tracerProvider = SdkTracerProvider.builder()
          .addSpanProcessor(SimpleSpanProcessor.create(LoggingSpanExporter.create()))
          .build();
      OpenTelemetrySdk.builder()
          .setTracerProvider(tracerProvider)
          // OpenTelemetry for Java doesn't register a propagator when you build
          // it in code, so register the W3C trace context and baggage propagators.
          .setPropagators(ContextPropagators.create(TextMapPropagator.composite(
              W3CTraceContextPropagator.getInstance(), W3CBaggagePropagator.getInstance())))
          .buildAndRegisterGlobal();

      var client = AnthropicOkHttpClient.fromEnv();

      var message = client.messages().create(MessageCreateParams.builder()
          .model(Model.CLAUDE_OPUS_5_6)
          .maxTokens(1024)
          .addUserMessage("Hello, Claude")
          .build());
      IO.println(message.content());

      tracerProvider.close();
  }
  ```

  ```php PHP
  use Anthropic\Client;
  use Anthropic\Messages\Model;
  use OpenTelemetry\API\Baggage\Propagation\BaggagePropagator;
  use OpenTelemetry\API\Trace\Propagation\TraceContextPropagator;
  use OpenTelemetry\Context\Propagation\MultiTextMapPropagator;
  use OpenTelemetry\SDK\Sdk;
  use OpenTelemetry\SDK\Trace\SpanExporter\ConsoleSpanExporterFactory;
  use OpenTelemetry\SDK\Trace\SpanProcessor\SimpleSpanProcessor;
  use OpenTelemetry\SDK\Trace\TracerProvider;

  // Register a tracer provider that prints each span to the console.
  $tracerProvider = new TracerProvider(
      new SimpleSpanProcessor((new ConsoleSpanExporterFactory())->create()),
  );
  Sdk::builder()
      ->setTracerProvider($tracerProvider)
      // OpenTelemetry for PHP doesn't register a propagator when you build
      // it in code, so register the W3C trace context and baggage propagators.
      ->setPropagator(new MultiTextMapPropagator([
          TraceContextPropagator::getInstance(),
          BaggagePropagator::getInstance(),
      ]))
      ->buildAndRegisterGlobal();

  $client = new Client();

  $message = $client->messages->create(
      maxTokens: 1024,
      messages: [['role' => 'user', 'content' => 'Hello, Claude']],
      model: Model::CLAUDE_OPUS_5_6,
  );
  echo $message;
  ```

  ```ruby Ruby
  require "anthropic"
  require "opentelemetry/sdk"

  # Register a tracer provider that prints each span to the console.
  OpenTelemetry::SDK.configure do |config|
    config.add_span_processor(
      OpenTelemetry::SDK::Trace::Export::SimpleSpanProcessor.new(
        OpenTelemetry::SDK::Trace::Export::ConsoleSpanExporter.new
      )
    )
  end

  client = Anthropic::Client.new

  message = client.messages.create(
    model: Anthropic::Model::CLAUDE_OPUS_5_6,
    max_tokens: 1024,
    messages: [{role: "user", content: "Hello, Claude"}]
  )
  puts(message.content)
  ```

  ```rust Rust
  use anthropic::{
      Client,
      types::messages::{MessageCreateParams, MessageParam, Model},
  };
  use opentelemetry::global;
  use opentelemetry_sdk::{propagation::TraceContextPropagator, trace::SdkTracerProvider};

  #[tokio::main]
  async fn main() -> anthropic::Result<()> {
      // Register a tracer provider that prints each span to the console.
      let provider = SdkTracerProvider::builder()
          .with_simple_exporter(opentelemetry_stdout::SpanExporter::default())
          .build();
      global::set_tracer_provider(provider);
      global::set_text_map_propagator(TraceContextPropagator::new());

      let client = Client::from_env()?;

      let question = MessageParam::user("Hello, Claude");
      let params = MessageCreateParams::builder()
          .model(Model::ClaudeOpus5_6)
          .max_tokens(1024)
          .messages([question])
          .build();
      let message = client.messages().create(params).await?;
      println!("{}", message.text());
      Ok(())
  }
  ```
</CodeGroup>

The console shows one [`anthropic.messages.create`](https://platform.claude.com/docs/en/api/opentelemetry/spans#anthropic-messages-create) span.
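
To see the SDK span nested in one of your own traces, make the call while your span is current. The following Python sketch assumes a tracer and a client set up as in this step. The function `ask`, the span name `handle_question`, and the attribute `app.content_blocks` are hypothetical names for illustration:

```python
def ask(tracer, client, question: str):
    """Hypothetical helper: send one request inside a parent span."""
    # "handle_question" is a placeholder name for your own unit of work.
    with tracer.start_as_current_span("handle_question") as span:
        # The request starts while your span is current, so the SDK span
        # should become a child of it.
        message = client.messages.create(
            model="claude-opus-5-6",
            max_tokens=1024,
            messages=[{"role": "user", "content": question}],
        )
        # "app.content_blocks" is a placeholder attribute on your own span.
        span.set_attribute("app.content_blocks", len(message.content))
        return message.content
```

Call it with `ask(trace.get_tracer("my-app"), client, "Hello, Claude")`, where `my-app` is a placeholder tracer name. The console should then show two spans that share one trace ID.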

## 3. Send spans to your observability platform

Replace the console exporter with an OTLP exporter that points to your observability platform. For the setup in your language, see the OpenTelemetry docs on [Python exporters](https://opentelemetry.io/docs/languages/python/exporters/), [TypeScript exporters](https://opentelemetry.io/docs/languages/js/exporters/), [.NET exporters](https://opentelemetry.io/docs/languages/dotnet/exporters/), [Go exporters](https://opentelemetry.io/docs/languages/go/exporters/), [Java SDK configuration](https://opentelemetry.io/docs/languages/java/configuration/), [PHP exporters](https://opentelemetry.io/docs/languages/php/exporters/), [Ruby exporters](https://opentelemetry.io/docs/languages/ruby/exporters/), or [Rust exporters](https://opentelemetry.io/docs/languages/rust/exporters/).
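
As a minimal sketch in Python, the following function registers an OTLP exporter over HTTP. It assumes that the `opentelemetry-exporter-otlp-proto-http` package is installed and that your endpoint needs no authentication headers. The name `configure_tracing` is hypothetical:

```python
def configure_tracing(service_name: str, endpoint: str):
    """Hypothetical helper: register a provider that exports spans over OTLP/HTTP."""
    # Imported here so that only processes that turn tracing on need these packages.
    from opentelemetry import trace
    from opentelemetry.exporter.otlp.proto.http.trace_exporter import OTLPSpanExporter
    from opentelemetry.sdk.resources import Resource
    from opentelemetry.sdk.trace import TracerProvider
    from opentelemetry.sdk.trace.export import BatchSpanProcessor

    # service.name identifies your application in the observability platform.
    provider = TracerProvider(resource=Resource.create({"service.name": service_name}))
    # Assumption: the endpoint accepts spans without authentication headers.
    exporter = OTLPSpanExporter(endpoint=endpoint)
    # The batch processor exports in the background instead of on each span end.
    provider.add_span_processor(BatchSpanProcessor(exporter))
    trace.set_tracer_provider(provider)
    return provider
```

For a local OpenTelemetry Collector on the default OTLP/HTTP port, you might call `configure_tracing("my-app", "http://localhost:4318/v1/traces")` before you create the client. Because spans are batched, call `shutdown()` on the returned provider when your application stops so that buffered spans are exported.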

## 4. Configure the SDK

Use the following options to control what your spans contain and where they are sent. You can set each option in your code. If the table lists an environment variable under an option’s name, you can set the option with that variable instead.

<Note>
  If you pass `open_telemetry` (typescript, java, php: `openTelemetry`; csharp: `OpenTelemetry`; go: `option.With…()`; rust: `.open_telemetry()`) to the client, it overrides all of that option’s environment variables, including the ones for nested keys. Any nested key that you leave out uses its default from the table, even if its environment variable is set.
</Note>

| Option | Use it to | Default |
| ----- | ----- | ----- |
| `traces.content_mode` (typescript, java, php: `traces.contentMode`; csharp: `Traces.ContentMode`; go: `option.WithOpenTelemetryTracesContentMode()`; rust: `Traces::content_mode()`)<br />`ANTHROPIC_OPEN_TELEMETRY_TRACES_CONTENT_MODE=content` | Include prompts and responses in spans. See [Content modes](https://platform.claude.com/docs/en/manage-claude/opentelemetry#choose-a-content-mode). | `metadata_only` |
| `traces.max_content_bytes` (typescript, java, php: `traces.maxContentBytes`; csharp: `Traces.MaxContentBytes`; go: `option.WithOpenTelemetryTracesMaxContentBytes()`; rust: `Traces::max_content_bytes()`)<br />`ANTHROPIC_OPEN_TELEMETRY_TRACES_MAX_CONTENT_BYTES` | Change the content limit of each span. See [Content limits](https://platform.claude.com/docs/en/manage-claude/opentelemetry#content-limits). | 0.75 MB |
| `conversation_id` (typescript, java, php: `conversationId`; csharp: `ConversationId`; go: `option.WithOpenTelemetryConversationID()`; rust: `.conversation_id()`) | Link several calls into one conversation. The SDK writes the ID to `gen_ai.conversation.id`. The ID is exported in both content modes, so don’t put personal data or secrets in it. | None |
| `tracer_provider` (typescript, java, php: `tracerProvider`; csharp: `AddSource("com.anthropic.sdk.csharp*")`; go: `option.WithTracerProvider()`; rust: `OpenTelemetry::tracer_provider()`) | Choose the tracer provider that gets the SDK’s spans. | The tracer provider you set up in [Register a tracer provider](https://platform.claude.com/docs/en/manage-claude/opentelemetry/sdk#register-a-tracer-provider) |
| `propagation` (go: `option.WithOpenTelemetryPropagation()`; rust: `OpenTelemetry::propagation()`)<br />`ANTHROPIC_OPEN_TELEMETRY_PROPAGATION=false` | Stop sending trace context and baggage headers with requests, for example when your HTTP client instrumentation already sends them. The SDK still emits spans. Available in every SDK except C#. | On |
| `open_telemetry` (typescript, java, php: `openTelemetry`; csharp: `OpenTelemetry`; go: `option.WithoutOpenTelemetry()`; rust: `.open_telemetry(false)`)<br />`ANTHROPIC_OPEN_TELEMETRY=false` | Turn spans off for one client, for example when another library already traces the SDK. | On |
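
Because an option set in code overrides the environment variables, you might want to copy their values into it yourself. The following Python sketch does that while it sets a tracer provider. The helper `open_telemetry_options` is hypothetical. It reads the byte limit as an integer and turns a setting off when its variable is `false`, the value that the table shows:

```python
import os

PREFIX = "ANTHROPIC_OPEN_TELEMETRY"


def open_telemetry_options(provider, env=os.environ):
    """Hypothetical helper: set a tracer provider and keep the environment settings."""
    # ANTHROPIC_OPEN_TELEMETRY=false turns spans off.
    if env.get(PREFIX) == "false":
        return False

    traces = {}
    if mode := env.get(f"{PREFIX}_TRACES_CONTENT_MODE"):
        traces["content_mode"] = mode
    if limit := env.get(f"{PREFIX}_TRACES_MAX_CONTENT_BYTES"):
        # max_content_bytes is an integer number of bytes.
        traces["max_content_bytes"] = int(limit)

    options = {"tracer_provider": provider}
    if traces:
        options["traces"] = traces
    if env.get(f"{PREFIX}_PROPAGATION") == "false":
        options["propagation"] = False
    # Keys that aren't set here fall back to the defaults in the table.
    return options
```

Pass the result to the client with `Anthropic(open_telemetry=open_telemetry_options(provider))`.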

The following example shows how to choose a tracer provider, record content, turn spans off for one client, and set a conversation ID:

<CodeGroup exclude="shell">
  ```python Python
  # Use a specific tracer provider and record content.
  # Setting open_telemetry overrides all ANTHROPIC_OPEN_TELEMETRY* environment variables.
  client = Anthropic(
      open_telemetry={"tracer_provider": provider, "traces": {"content_mode": "content"}}
  )

  # Turn spans off for one client.
  quiet_client = Anthropic(open_telemetry=False)

  # Set a conversation ID with with_options(), which returns a copy of the client.
  # with_options() replaces the whole option, so start from client.open_telemetry.
  message = client.with_options(
      open_telemetry={**client.open_telemetry, "conversation_id": "conv_42"}
  ).messages.create(
      model="claude-opus-5-6",
      max_tokens=1024,
      messages=[{"role": "user", "content": "Hello, Claude"}],
  )
  ```

  ```typescript TypeScript
  // Use a specific tracer provider and record content.
  // Setting openTelemetry overrides all ANTHROPIC_OPEN_TELEMETRY* environment variables.
  const client = new Anthropic({
    openTelemetry: { tracerProvider: provider, traces: { contentMode: "content" } }
  });

  // Turn spans off for one client.
  const quietClient = new Anthropic({ openTelemetry: false });

  // Set a conversation ID in the request options of one call.
  const message = await client.messages.create(
    {
      model: "claude-opus-5-6",
      max_tokens: 1024,
      messages: [{ role: "user", content: "Hello, Claude" }]
    },
    { openTelemetry: { conversationId: "conv_42" } }
  );
  ```

  ```csharp C#
  // Use a specific tracer provider: add the SDK's source to it.
  using var tracerProvider = Sdk.CreateTracerProviderBuilder()
      .AddSource("com.anthropic.sdk.csharp*")
      .AddConsoleExporter()
      .Build();

  // Record content.
  // Setting OpenTelemetry overrides all ANTHROPIC_OPEN_TELEMETRY* environment variables.
  AnthropicClient client = new()
  {
      OpenTelemetry = new() { Traces = new() { ContentMode = OpenTelemetryContentMode.Content } },
  };

  // Turn spans off for one client.
  AnthropicClient quietClient = new() { OpenTelemetry = false };

  // Set a conversation ID for the calls of one conversation.
  var conversation = client.WithOptions(options => options with
  {
      OpenTelemetryRequest = new() { ConversationId = "conv_42" },
  });
  var message = await conversation.Messages.Create(new MessageCreateParams
  {
      Model = Model.ClaudeOpus5_6,
      MaxTokens = 1024,
      Messages = [new UserMessageParam { Content = "Hello, Claude" }],
  });
  ```

  ```go Go
  // Use a specific tracer provider and record content.
  client := anthropic.NewClient(
  	option.WithTracerProvider(provider),
  	option.WithOpenTelemetryTracesContentMode(option.OpenTelemetryContentModeContent),
  )

  // Turn spans off for one client.
  quietClient := anthropic.NewClient(option.WithoutOpenTelemetry())

  // Set a conversation ID in the request options of one call.
  message, err := client.Messages.New(ctx, anthropic.MessageNewParams{
  	Model:     anthropic.ModelClaudeOpus5_6,
  	MaxTokens: 1024,
  	Messages: []anthropic.MessageParam{
  		anthropic.NewUserMessage(anthropic.NewTextBlock("Hello, Claude")),
  	},
  }, option.WithOpenTelemetryConversationID("conv_42"))
  ```

  ```java Java
  // A client reads the environment variables only when you build it with fromEnv().
  // The system properties anthropic.openTelemetry, anthropic.openTelemetryTracesContentMode,
  // and anthropic.openTelemetryTracesMaxContentBytes take precedence over the environment
  // variables.

  // Use a specific tracer provider and record content. Start from
  // OpenTelemetryOptions.fromEnv() to keep the options that fromEnv() read.
  var envOptions = OpenTelemetryOptions.fromEnv();
  var client = AnthropicOkHttpClient.builder()
      .fromEnv()
      .openTelemetry(envOptions.toBuilder()
          .tracerProvider(tracerProvider)
          .traces(envOptions.traces().toBuilder()
              .contentMode(OpenTelemetryContentMode.CONTENT)
              .build())
          .build())
      .build();

  // Turn spans off for one client.
  var quietClient = AnthropicOkHttpClient.builder()
      .fromEnv()
      .openTelemetry(false)
      .build();

  // Set a conversation ID in the request options of one call.
  var params = MessageCreateParams.builder()
      .model(Model.CLAUDE_OPUS_5_6)
      .maxTokens(1024)
      .addUserMessage("Hello, Claude")
      .build();
  var message = client.messages().create(params, RequestOptions.builder()
      .openTelemetry(OpenTelemetryRequestOptions.builder()
          .conversationId("conv_42")
          .build())
      .build());
  ```

  ```php PHP
  // Use a specific tracer provider and record content.
  // Setting openTelemetry overrides all ANTHROPIC_OPEN_TELEMETRY* environment variables.
  $client = new Client(
      openTelemetry: ['tracerProvider' => $tracerProvider, 'traces' => ['contentMode' => 'content']],
  );

  // Turn spans off for one client.
  $quietClient = new Client(openTelemetry: false);

  // Set a conversation ID in the request options of one call.
  $message = $client->messages->create(
      maxTokens: 1024,
      messages: [['role' => 'user', 'content' => 'Hello, Claude']],
      model: Model::CLAUDE_OPUS_5_6,
      requestOptions: ['openTelemetry' => ['conversationId' => 'conv_42']],
  );
  ```

  ```ruby Ruby
  # Use a specific tracer provider and record content.
  # Setting open_telemetry overrides all ANTHROPIC_OPEN_TELEMETRY* environment variables.
  client = Anthropic::Client.new(
    open_telemetry: {
      tracer_provider: OpenTelemetry.tracer_provider,
      traces: {content_mode: :content}
    }
  )

  # Turn spans off for one client.
  quiet_client = Anthropic::Client.new(open_telemetry: false)

  # Set a conversation ID in the request options of one call.
  message = client.messages.create(
    model: Anthropic::Model::CLAUDE_OPUS_5_6,
    max_tokens: 1024,
    messages: [{role: "user", content: "Hello, Claude"}],
    request_options: {open_telemetry: {conversation_id: "conv_42"}}
  )
  ```

  ```rust Rust
  // Use a specific tracer provider and record content.
  // Setting open_telemetry overrides all ANTHROPIC_OPEN_TELEMETRY* environment variables.
  let options = OpenTelemetry::new()
      .tracer_provider(provider)
      .traces(Traces::new().content_mode(ContentMode::Content));
  let client = ClientBuilder::from_env().open_telemetry(options).build()?;

  // Turn spans off for one client.
  let quiet_client = ClientBuilder::from_env().open_telemetry(false).build()?;

  // Set a conversation ID for one request.
  let question = MessageParam::user("Hello, Claude");
  let params = MessageCreateParams::builder()
      .model(Model::ClaudeOpus5_6)
      .max_tokens(1024)
      .messages([question])
      .build();
  let message = client
      .messages()
      .create(params)
      .conversation_id("conv_42")
      .await?;
  ```
</CodeGroup>
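
A conversation ID links calls only when every turn reuses the same value. The following Python sketch generates one random ID and sends each turn through the same client copy. The function `run_conversation` and the `conv_` plus UUID format are illustrative, and the sketch assumes that spans are turned on for `client`:

```python
import uuid


def run_conversation(client, questions):
    """Hypothetical helper: send several turns under one conversation ID."""
    # A random ID carries no personal data. The format is an illustrative choice.
    conversation_id = f"conv_{uuid.uuid4().hex}"
    # with_options() replaces the whole option, so start from client.open_telemetry.
    traced = client.with_options(
        open_telemetry={**client.open_telemetry, "conversation_id": conversation_id}
    )

    history = []
    for question in questions:
        history.append({"role": "user", "content": question})
        message = traced.messages.create(
            model="claude-opus-5-6",
            max_tokens=1024,
            messages=history,
        )
        # Keep the reply so that the next turn includes the full conversation.
        history.append({"role": "assistant", "content": message.content})
    return conversation_id, history
```

You can then filter on `gen_ai.conversation.id` in your observability platform to find the spans of that conversation.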

## Next steps

<CardGroup cols={2}>
  <Card title="Set up API tracing" icon="cloud" href="https://platform.claude.com/docs/en/manage-claude/opentelemetry/api">
    Get observability into the Claude API.
  </Card>

  <Card title="See example traces" icon="sitemap" href="https://platform.claude.com/docs/en/manage-claude/opentelemetry#example-traces-and-how-to-read-them">
    Follow a request from your client into the Claude API.
  </Card>
</CardGroup>

## Tracing a stream

A stream’s `anthropic.messages.create` span ends when your code reads the whole stream or closes it. If you stop reading early, close the stream so that the span ends. In content mode, the span includes the model response only when you read the stream with `messages.stream()` (go: `Messages.NewStreaming()`; java: `messages().createStreaming()`; csharp: `Messages.CreateStreaming()`; php: `messages->createStream()`; rust: `create_stream(params).accumulate()`).
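
In Python, a `with` block closes the stream even when you leave the read loop early. The following sketch stops after a fixed number of characters. The function `read_preview` and its `max_chars` parameter are hypothetical:

```python
def read_preview(client, prompt: str, max_chars: int = 200) -> str:
    """Hypothetical helper: read only the start of a streamed response."""
    text = ""
    with client.messages.stream(
        model="claude-opus-5-6",
        max_tokens=1024,
        messages=[{"role": "user", "content": prompt}],
    ) as stream:
        for chunk in stream.text_stream:
            text += chunk
            if len(text) >= max_chars:
                break  # Stop reading before the stream is finished.
    # Leaving the with block closed the stream, which should end the SDK span.
    return text[:max_chars]
```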

Spans that you start while you read a stream are siblings of the SDK span, not its children. To group them with the request, start your own span around both the call and the read loop.
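
The following Python sketch shows that grouping. The function `stream_in_span`, the `handle_chunk` callback, and the span names `chat_turn` and `handle_chunk` are hypothetical:

```python
def stream_in_span(tracer, client, prompt: str, handle_chunk) -> None:
    """Hypothetical helper: group a streamed request and its processing in one span."""
    # "chat_turn" is a placeholder parent span around the call and the read loop.
    with tracer.start_as_current_span("chat_turn"):
        with client.messages.stream(
            model="claude-opus-5-6",
            max_tokens=1024,
            messages=[{"role": "user", "content": prompt}],
        ) as stream:
            for chunk in stream.text_stream:
                # A child of "chat_turn" and a sibling of the SDK span.
                with tracer.start_as_current_span("handle_chunk"):
                    handle_chunk(chunk)
```

The `anthropic.messages.create` span and the `handle_chunk` spans should all appear under `chat_turn`. One span for each chunk keeps the example short but produces many spans, so in practice you might trace only the expensive steps.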

## Tracing a Managed Agents self-hosted sandbox

In a Managed Agents [self-hosted sandbox](https://platform.claude.com/docs/en/managed-agents/self-hosted-sandboxes), your sandbox runs the tools, so the tool spans come from the SDK instead of the API. The environment worker in the Python, TypeScript, and Go SDKs emits a span for each tool that it runs and each request that it sends. It groups them under one [`anthropic.environment.work`](https://platform.claude.com/docs/en/api/opentelemetry/spans#anthropic-environment-work) span for each work item.

To get these spans:

1. In the process that runs the worker, [set up SDK tracing](https://platform.claude.com/docs/en/manage-claude/opentelemetry/sdk#install-the-sdk) as in steps 1 to 4.
2. Allow network traffic from the sandbox to your observability platform or OpenTelemetry Collector.
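
To check the second step, you can test the connection from inside the sandbox before the worker starts. The following Python sketch uses a hypothetical helper, `can_reach`, and assumes that the sandbox connects to the endpoint directly instead of through a proxy:

```python
import socket
from urllib.parse import urlsplit


def can_reach(endpoint: str, timeout: float = 3.0) -> bool:
    """Hypothetical helper: report whether a TCP connection to the endpoint opens."""
    url = urlsplit(endpoint)
    # Use the scheme's standard port when the URL doesn't name one.
    port = url.port or (443 if url.scheme == "https" else 80)
    try:
        # Assumption: traffic leaves the sandbox directly, not through a proxy.
        with socket.create_connection((url.hostname, port), timeout=timeout):
            return True
    except OSError:
        # Covers DNS failures, refused connections, and timeouts.
        return False
```

A successful connection shows only that the network path is open. It doesn’t confirm that the endpoint accepts your spans or credentials.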

When the worker sends a tool result, that request’s API span is nested under its SDK span.

## Trace context and baggage

With each request, the SDK uses your application’s propagator to send the trace context to the API in headers such as `traceparent`. If that propagator also writes baggage, the SDK sends your baggage too, which is how you can [identify your end users](https://platform.claude.com/docs/en/manage-claude/opentelemetry/sdk#identify-your-end-users). To send the trace context without baggage, register only the W3C trace context propagator.
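
OpenTelemetry for Python propagates both trace context and baggage by default. As a sketch, the following function replaces that default with the trace context propagator alone. The name `send_trace_context_only` is hypothetical:

```python
def send_trace_context_only() -> None:
    """Hypothetical helper: propagate W3C trace context without baggage."""
    # Imported here so that only processes that turn tracing on need the package.
    from opentelemetry.propagate import set_global_textmap
    from opentelemetry.trace.propagation.tracecontext import (
        TraceContextTextMapPropagator,
    )

    # Replaces the global propagator, so the baggage header is no longer written.
    set_global_textmap(TraceContextTextMapPropagator())
```

Call it once at startup. The propagator is global, so the change also applies to other instrumentation in the process that uses it.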

To stop the SDK from sending these headers, for example when your HTTP client instrumentation already sends them, turn off the SDK’s propagation:

<CodeGroup exclude="shell">
  ```python Python
  client = Anthropic(open_telemetry={"propagation": False})
  ```

  <CodeGroupItem>
    ```typescript TypeScript
    const client = new Anthropic({ openTelemetry: { propagation: false } });
    ```

    Set `propagation: false` if you use `@opentelemetry/instrumentation-undici`, which `@opentelemetry/auto-instrumentations-node` includes. Otherwise, an [undici instrumentation bug](https://github.com/open-telemetry/opentelemetry-js-contrib/issues/3711) adds a second `traceparent` header to each request, which makes the trace context invalid.
  </CodeGroupItem>

  ```csharp C#
  using System.Diagnostics;

  // The SDK writes these headers with .NET's DistributedContextPropagator.
  // The no-output propagator stops these headers for every HttpClient in the process.
  // Set it before you create any client.
  DistributedContextPropagator.Current = DistributedContextPropagator.CreateNoOutputPropagator();

  AnthropicClient client = new();
  ```

  ```go Go
  client := anthropic.NewClient(option.WithOpenTelemetryPropagation(false))
  ```

  ```java Java
  var envOptions = OpenTelemetryOptions.fromEnv();
  var client = AnthropicOkHttpClient.builder()
      .fromEnv()
      .openTelemetry(envOptions.toBuilder()
          .propagation(false)
          .build())
      .build();
  ```

  ```php PHP
  $client = new Client(openTelemetry: ['propagation' => false]);
  ```

  ```ruby Ruby
  client = Anthropic::Client.new(open_telemetry: {propagation: false})
  ```

  ```rust Rust
  use anthropic::{ClientBuilder, telemetry::OpenTelemetry};

  #[tokio::main]
  async fn main() -> anthropic::Result<()> {
      let options = OpenTelemetry::new().propagation(false);
      let client = ClientBuilder::from_env().open_telemetry(options).build()?;
      Ok(())
  }
  ```
</CodeGroup>
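
To find out whether both the SDK and your HTTP client instrumentation send the header, inspect the `traceparent` values of an outgoing request. The following Python sketch checks them against version `00` of the W3C format. The helper `is_valid_traceparent` is hypothetical, and it assumes that you capture the header values yourself, for example with a test server:

```python
import re

# Version 00 format: version-trace_id-parent_id-flags, in lowercase hex.
TRACEPARENT_V00 = re.compile(r"00-([0-9a-f]{32})-([0-9a-f]{16})-[0-9a-f]{2}")


def is_valid_traceparent(values: list) -> bool:
    """Hypothetical helper: check the traceparent values captured from one request."""
    # More than one value means that two components wrote the header.
    if len(values) != 1:
        return False
    # fullmatch also rejects duplicates that were joined into one value with a comma.
    match = TRACEPARENT_V00.fullmatch(values[0])
    if match is None:
        return False
    trace_id, parent_id = match.groups()
    # An all-zero trace ID or parent ID is invalid.
    return int(trace_id, 16) != 0 and int(parent_id, 16) != 0
```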

While the SDK calls an [MCP tool](https://platform.claude.com/docs/en/agents-and-tools/mcp-connector#client-side-mcp-helpers), the SDK’s tool span is the current span. Some MCP client libraries send the trace context to the MCP server in `_meta`, so a server that reads it can add its spans to your trace under that tool span. The Python `mcp` package from version 2.0 and the C# `ModelContextProtocol` package do this. The TypeScript, Go, Java, Ruby, and PHP MCP SDKs don’t do it on their own.
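
If your MCP client library doesn’t send the trace context, you might add it to `_meta` yourself. The following Python sketch shows only the shape of the tool call parameters. The helper `tool_call_params` is hypothetical, and it assumes that the server reads W3C keys such as `traceparent` from `_meta`. How you attach `_meta` to a call depends on your client library:

```python
def tool_call_params(name: str, arguments: dict, inject) -> dict:
    """Hypothetical helper: build MCP tool call parameters with trace context."""
    meta = {}
    # inject writes the current context into the dict, using keys like "traceparent".
    inject(meta)

    params = {"name": name, "arguments": arguments}
    # Assumption: the server reads the W3C keys directly from _meta.
    if meta:
        params["_meta"] = meta
    return params
```

In Python, pass `opentelemetry.propagate.inject` as `inject`, and build the parameters while the tool span is current. If your propagator writes baggage, `inject` adds it to `_meta` too.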

### Identify your end users

[Baggage](https://opentelemetry.io/docs/concepts/signals/baggage/) is a set of key-value pairs in a request’s W3C `baggage` header. To set [`user.id`](https://platform.claude.com/docs/en/api/opentelemetry/spans#user.id) on the [API spans](https://platform.claude.com/docs/en/manage-claude/opentelemetry/api) for a request, send a `user.id` baggage entry with your end user’s ID. Use an opaque ID, not an email address: to protect user privacy, the API drops any `user.id` that contains one.
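
If your accounts are keyed by email address, one way to get an opaque ID is a keyed hash (HMAC-SHA256). The following Python sketch is one possible approach, not a requirement of the API. The helper `opaque_user_id`, its `secret` key, and the 32-character length are illustrative choices:

```python
import hashlib
import hmac


def opaque_user_id(account_id: str, secret: bytes) -> str:
    """Hypothetical helper: derive a stable, opaque ID from an account identifier."""
    # The secret key prevents someone from recomputing IDs from guessed addresses.
    digest = hmac.new(secret, account_id.encode("utf-8"), hashlib.sha256).hexdigest()
    # Illustrative choice: keep 32 hex characters (128 bits). Hex digits need no
    # percent-encoding in a baggage header.
    return digest[:32]
```

The same account and key always produce the same ID, so changing the key changes every user’s ID. Send the result as the `user.id` value.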

<CodeGroup>
  ```bash cURL
  curl https://api.anthropic.com/v1/messages \
    -H "x-api-key: $ANTHROPIC_API_KEY" \
    -H "anthropic-version: 2026-10-21" \
    -H "content-type: application/json" \
    -H "baggage: user.id=4f2a" \
    -d '{
      "model": "claude-opus-5-6",
      "max_tokens": 1024,
      "messages": [
        {"role": "user", "content": "Hello, Claude"}
      ]
    }'
  ```

  ```bash CLI
  ANTHROPIC_CUSTOM_HEADERS="baggage: user.id=4f2a" ant messages create \
    --model claude-opus-5-6 \
    --max-tokens 1024 \
    --message '{role: user, content: "Hello, Claude"}'
  ```

  ```python Python
  from anthropic import Anthropic
  from opentelemetry import baggage, context

  client = Anthropic()

  token = context.attach(baggage.set_baggage("user.id", "4f2a"))
  try:
      message = client.messages.create(
          model="claude-opus-5-6",
          max_tokens=1024,
          messages=[{"role": "user", "content": "Hello, Claude"}],
      )
  finally:
      context.detach(token)
  ```

  ```typescript TypeScript
  import Anthropic from "@anthropic-ai/sdk";
  import { context, propagation } from "@opentelemetry/api";

  const client = new Anthropic();

  const userBaggage = propagation.createBaggage({ "user.id": { value: "4f2a" } });
  const message = await context.with(propagation.setBaggage(context.active(), userBaggage), () =>
    client.messages.create({
      model: "claude-opus-5-6",
      max_tokens: 1024,
      messages: [{ role: "user", content: "Hello, Claude" }]
    })
  );
  ```

  ```csharp C#
  using System.Diagnostics;
  // ...
  // Register this source with AddSource on your tracer provider, so that it records the activity.
  ActivitySource source = new("MyApp");
  AnthropicClient client = new();

  // The SDK sends the current activity's baggage.
  using var activity = source.StartActivity("chat");
  activity?.SetBaggage("user.id", "4f2a");
  var message = await client.Messages.Create(new MessageCreateParams
  {
      Model = Model.ClaudeOpus5_6,
      MaxTokens = 1024,
      Messages = [new UserMessageParam { Content = "Hello, Claude" }],
  });
  ```

  ```go Go
  client := anthropic.NewClient()

  member, _ := baggage.NewMember("user.id", "4f2a")
  userBaggage, _ := baggage.New(member)
  ctx := baggage.ContextWithBaggage(context.Background(), userBaggage)
  message, err := client.Messages.New(ctx, anthropic.MessageNewParams{
  	Model:     anthropic.ModelClaudeOpus5_6,
  	MaxTokens: 1024,
  	Messages: []anthropic.MessageParam{
  		anthropic.NewUserMessage(anthropic.NewTextBlock("Hello, Claude")),
  	},
  })
  ```

  ```java Java
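  import com.anthropic.client.okhttp.AnthropicOkHttpClient;
  import com.anthropic.models.messages.MessageCreateParams;
  import com.anthropic.models.messages.Model;
  import io.opentelemetry.api.baggage.Baggage;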

  void main() {
      var client = AnthropicOkHttpClient.fromEnv();

      try (var scope = Baggage.current().toBuilder().put("user.id", "4f2a").build().makeCurrent()) {
          var message = client.messages().create(MessageCreateParams.builder()
              .model(Model.CLAUDE_OPUS_5_6)
              .maxTokens(1024)
              .addUserMessage("Hello, Claude")
              .build());
      }
  }
  ```

  ```php PHP
  use Anthropic\Client;
  use Anthropic\Messages\Model;
  use OpenTelemetry\API\Baggage\Baggage;

  $client = new Client();

  $scope = Baggage::getBuilder()->set('user.id', '4f2a')->build()->activate();
  try {
      $message = $client->messages->create(
          maxTokens: 1024,
          messages: [['role' => 'user', 'content' => 'Hello, Claude']],
          model: Model::CLAUDE_OPUS_5_6,
      );
  } finally {
      $scope->detach();
  }
  ```

  ```ruby Ruby
  require "anthropic"
  require "opentelemetry/sdk"

  client = Anthropic::Client.new

  OpenTelemetry::Context.with_current(OpenTelemetry::Baggage.set_value("user.id", "4f2a")) do
    client.messages.create(
      model: Anthropic::Model::CLAUDE_OPUS_5_6,
      max_tokens: 1024,
      messages: [{role: "user", content: "Hello, Claude"}]
    )
  end
  ```

  ```rust Rust
  use anthropic::{
      Client,
      types::messages::{MessageCreateParams, MessageParam, Model},
  };
  use opentelemetry::{
      Context, KeyValue, baggage::BaggageExt, global, propagation::TextMapCompositePropagator,
      trace::FutureExt,
  };
  use opentelemetry_sdk::propagation::{BaggagePropagator, TraceContextPropagator};

  #[tokio::main]
  async fn main() -> anthropic::Result<()> {
      // Register a propagator that also writes baggage.
      global::set_text_map_propagator(TextMapCompositePropagator::new(vec![
          Box::new(TraceContextPropagator::new()),
          Box::new(BaggagePropagator::new()),
      ]));

      let client = Client::from_env()?;

      let question = MessageParam::user("Hello, Claude");
      let params = MessageCreateParams::builder()
          .model(Model::ClaudeOpus5_6)
          .max_tokens(1024)
          .messages([question])
          .build();

      let context = Context::current_with_baggage([KeyValue::new("user.id", "4f2a")]);
      let create = async { client.messages().create(params).await };
      let message = create.with_context(context).await?;
      Ok(())
  }
  ```
</CodeGroup>
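
If your only user identifier is personal data, such as an email address, one way to get an opaque ID is a keyed hash. The following minimal sketch uses HMAC-SHA256, which is a choice made for this example and not an API requirement. The `opaque_user_id` helper, the secret, and the 32-character length are assumptions.

```python Python
import hashlib
import hmac


def opaque_user_id(internal_id, secret):
    """Hypothetical helper: map an identifier to a stable, opaque hex string."""
    digest = hmac.new(secret, internal_id.encode("utf-8"), hashlib.sha256)
    # Assumption: 32 hex characters (128 bits) are enough to keep IDs distinct.
    return digest.hexdigest()[:32]


# Placeholder secret: load the real one from your secret store.
SECRET = b"replace-with-a-random-secret"

user_id = opaque_user_id("jo@example.com", SECRET)
# Hex characters don't need percent-encoding in a baggage value.
baggage_header = f"user.id={user_id}"
print(baggage_header)
```

The same input and secret always produce the same ID, so a user’s requests share one `user.id`. Unlike with a plain hash, someone who sees the ID can’t test guessed email addresses against it without the secret.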

## Troubleshooting

| Problem | What to check |
| ----- | ----- |
| No spans from the SDK | Register the tracer provider before the first call. Make sure that you installed the SDK as in [Install the SDK](https://platform.claude.com/docs/en/manage-claude/opentelemetry/sdk#install-the-sdk) and that `ANTHROPIC_OPEN_TELEMETRY` isn’t `false`. |
| In TypeScript, importing `@opentelemetry/exporter-trace-otlp-http` fails with “Named export ‘SeverityNumber’ not found” | From version 0.300.0, the exporter needs a newer `@opentelemetry/api` than `@opentelemetry/sdk-trace-node` allows. To keep `@opentelemetry/sdk-trace-node`, install an earlier exporter with `npm install @opentelemetry/exporter-trace-otlp-http@"<0.300"`. To use the latest exporter, replace `@opentelemetry/sdk-trace-node` with the packages in [Install the SDK](https://platform.claude.com/docs/en/manage-claude/opentelemetry/sdk#install-the-sdk), and set up your tracer provider as in [Register a tracer provider](https://platform.claude.com/docs/en/manage-claude/opentelemetry/sdk#register-a-tracer-provider). |
| The Java SDK doesn’t send spans to the registered tracer provider, or doesn’t send trace context to the API | Check whether another dependency sets `opentelemetry-api` to a version below 1.57.0. If so, upgrade `opentelemetry-api` to 1.57.0 or later. |
| The SDK spans don’t nest under your spans, or the spans that your tool creates don’t nest under the tool span | Call the SDK from inside one of your own spans, as the example in [Connect API spans to your own traces](https://platform.claude.com/docs/en/manage-claude/opentelemetry/api#connect-api-spans-to-your-own-traces) does. In Go, start the spans that your tool creates from the `ctx` that the tool runner passes to it. Also check that your tracer provider is set up as in [Register a tracer provider](https://platform.claude.com/docs/en/manage-claude/opentelemetry/sdk#register-a-tracer-provider). |
| Requests from the SDK don’t have a `traceparent` header | Register the W3C trace context propagator with OpenTelemetry. The SDK writes the headers with your application’s propagator. |
| API spans don’t have `user.id` | In every language except C#, register the W3C baggage propagator with OpenTelemetry. In TypeScript, also register a context manager, as [Register a tracer provider](https://platform.claude.com/docs/en/manage-claude/opentelemetry/sdk#register-a-tracer-provider) shows. Make sure that the ID doesn’t contain an email address. The API doesn’t set `user.id` if your organization has a [HIPAA or FERPA data-handling restriction with Anthropic](https://platform.claude.com/docs/en/manage-claude/opentelemetry#choose-a-content-mode). For Managed Agents turns, see [`anthropic.session.turn`](https://platform.claude.com/docs/en/api/opentelemetry/spans#anthropic-session-turn). |
| A stream’s SDK span doesn’t end or doesn’t have the response | See [Tracing a stream](https://platform.claude.com/docs/en/manage-claude/opentelemetry/sdk#trace-a-stream). |
| Each request appears twice | A request’s SDK span and API span have the same name. Use the span kind or `service.name` to tell them apart. If another library also traces the SDK, turn off tracing in either that library or the SDK. |
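
The `traceparent` and `user.id` checks in this table can be sketched as a function over a request’s headers. It assumes that you already captured the outgoing headers, for example with a proxy. The `diagnose` and `parse_baggage` helpers are hypothetical, and the email pattern is a rough guess, not the rule that the API applies.

```python Python
import re
from urllib.parse import unquote

# Assumption: a rough email pattern, not the API's own check.
EMAIL = re.compile(r"[^@\s]+@[^@\s]+\.[^@\s]+")


def parse_baggage(header):
    """Hypothetical helper: parse a W3C baggage header into a dict, ignoring properties."""
    entries = {}
    for member in header.split(","):
        # Properties follow the first ";" in a list member.
        key, separator, value = member.split(";", 1)[0].partition("=")
        if separator:
            entries[key.strip()] = unquote(value.strip())
    return entries


def diagnose(headers):
    """Hypothetical helper: list likely propagation problems in a request's headers."""
    headers = {name.lower(): value for name, value in headers.items()}
    problems = []
    if "traceparent" not in headers:
        problems.append("no traceparent: register the trace context propagator")
    user_id = parse_baggage(headers.get("baggage", "")).get("user.id")
    if user_id is None:
        problems.append("no user.id: set the baggage entry and register the baggage propagator")
    elif EMAIL.search(user_id):
        problems.append("user.id looks like it contains an email address")
    return problems


for problem in diagnose({"Baggage": "user.id=jo%40example.com"}):
    print(problem)
```

An empty list only means that the headers look right. The other causes in the table, such as a data-handling restriction, can still apply.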

## Availability

SDK tracing is available on every model.

### API support

* **[Managed Agents](https://platform.claude.com/docs/en/managed-agents/overview)**: The SDK traces the requests that your code sends, such as the events that you send to a session. The Python, TypeScript, and Go SDKs also trace each tool that their session tool runner runs and, in a self-hosted sandbox, each tool that their environment worker runs. API tracing covers the session and the agent’s work in it, such as model requests and the tools that the API runs.

#### Claude API, [Claude Platform on AWS](https://platform.claude.com/docs/en/build-with-claude/claude-platform-on-aws), [Claude Models on Google Cloud (Anthropic managed)](https://platform.claude.com/docs/en/build-with-claude/claude-models-on-google-cloud/anthropic-managed)

| API | Status | Models |
| ----- | ----- | ----- |
| [Messages API](https://platform.claude.com/docs/en/build-with-claude/working-with-messages) | Available | [All models](https://platform.claude.com/docs/en/models/overview) |
| [Managed Agents](https://platform.claude.com/docs/en/managed-agents/overview) | Available | All models |

#### [Amazon Bedrock](https://platform.claude.com/docs/en/build-with-claude/claude-in-amazon-bedrock), [Amazon Bedrock (bedrock-runtime)](https://platform.claude.com/docs/en/build-with-claude/claude-on-amazon-bedrock-legacy), [Claude Models on Google Cloud (Google managed)](https://platform.claude.com/docs/en/build-with-claude/claude-models-on-google-cloud/google-managed), [Microsoft Foundry](https://platform.claude.com/docs/en/build-with-claude/claude-in-microsoft-foundry)

| API | Status | Models |
| ----- | ----- | ----- |
| [Messages API](https://platform.claude.com/docs/en/build-with-claude/working-with-messages) | Available | All models |