---
title: Set up OpenTelemetry with the Claude API
url: https://platform.claude.com/docs/en/manage-claude/opentelemetry/api
description: Add a destination to send OpenTelemetry traces of your Messages API requests and Managed Agents sessions to your observability platform.
featureMetadata:
  topic:
    title: OpenTelemetry
    url: https://platform.claude.com/docs/en/manage-claude/opentelemetry
  status: stable
  zdr:
    eligibility: eligible
    note: Restrictions apply to [Covered Models](https://platform.claude.com/docs/en/manage-claude/api-and-data-retention#model-specific-data-retention-requirements). Spans have the same ZDR eligibility as the feature that produces them. HIPAA organizations can export metadata. SDK spans go directly from your environment to your exporter. After delivery, the data is held by the service that you chose, outside Anthropic, under that service's retention and access controls.
  supportedModels:
    - claude-fable-5-2
    - claude-mythos-5-2
    - claude-fable-5-1
    - claude-mythos-5-1
    - claude-fable-5
    - claude-mythos-5
    - claude-mythos-preview
    - claude-opus-5-6
    - claude-opus-5-5
    - claude-opus-5
    - claude-sonnet-5-6
    - claude-sonnet-5-5
    - claude-sonnet-5
    - claude-haiku-5-5
    - claude-haiku-4-5-20251001
    - claude-opus-4-8
    - claude-opus-4-7
    - claude-opus-4-6
    - claude-sonnet-4-6
    - claude-opus-4-5-20251101
  supportedPlatforms:
    Claude API: stable
    Claude Platform on AWS: stable
    Claude Models on Google Cloud (Anthropic managed): stable
---

With OpenTelemetry, the Claude API can emit a span for each model request and each tool use that it runs. You can view these spans in your observability platform without changing your code.

To receive these spans, add a *destination*. A destination tells the API your observability platform’s OTLP endpoint and how to authenticate with it.

## What you need

* **The admin role** in a Claude Console organization, to add and change destinations. The developer role can view them.
* **An OTLP/HTTP endpoint** that accepts protobuf encoding at an HTTPS URL on port 443. An [OpenTelemetry Collector](https://opentelemetry.io/docs/collector/)’s OTLP/HTTP receiver listens on port 4318 by default. Set it to accept HTTPS on port 443, or put a load balancer or reverse proxy in front of it.
* **Credentials for the endpoint**, such as an API key.
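
If you run your own Collector, the following minimal sketch shows one way to meet the endpoint and credential requirements. It assumes the Collector Contrib distribution, which includes the `bearertokenauth` extension. The certificate paths and the `OTLP_RECEIVER_TOKEN` environment variable are hypothetical, and the `debug` exporter stands in for your observability platform’s exporter.

```yaml
extensions:
  bearertokenauth:
    # Hypothetical variable name. Senders must present "Bearer <this value>".
    token: ${env:OTLP_RECEIVER_TOKEN}

receivers:
  otlp:
    protocols:
      http:
        # Listen on port 443 instead of the default 4318.
        endpoint: 0.0.0.0:443
        tls:
          # Hypothetical paths to the certificate and key for your hostname.
          cert_file: /etc/otelcol/tls/server.crt
          key_file: /etc/otelcol/tls/server.key
        auth:
          authenticator: bearertokenauth

exporters:
  # Placeholder: replace with the exporter for your observability platform.
  debug: {}

service:
  extensions: [bearertokenauth]
  pipelines:
    traces:
      receivers: [otlp]
      exporters: [debug]
```

On Linux, binding to port 443 usually needs extra privileges, which is one reason to terminate TLS at a load balancer or reverse proxy instead.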

Access works differently on the cloud platforms:

* **Claude Platform on AWS:** Sign in to the Console through the AWS Console, as [Signing in](https://platform.claude.com/docs/en/build-with-claude/claude-platform-on-aws#signing-in) describes.
* **Claude Models on Google Cloud (Anthropic managed):** Your [IAM role](https://platform.claude.com/docs/en/build-with-claude/claude-models-on-google-cloud/anthropic-managed#iam-roles) sets what you can do. `roles/claude.admin` lets you [open the Console](https://platform.claude.com/docs/en/build-with-claude/claude-models-on-google-cloud/anthropic-managed#using-the-claude-console) and add and change destinations. `roles/claude.user` lets you view them with the API.

## 1. Add a destination

<Info>
  When you add a telemetry destination, Anthropic will send traces of Claude Platform activity in your organization to the third-party provider’s OTLP/HTTP endpoint that you specify, in accordance with your provider terms and access controls. After delivery, the data is held by the service that you chose, outside Anthropic, under that service’s retention and access controls.
</Info>

1. In the Console, open your organization’s [OpenTelemetry settings page](https://platform.claude.com/settings/opentelemetry) and click **Add destination**.

2. Configure the destination:

   | Field | What to enter |
   | ----- | ----- |
   | **Provider** | Your observability platform, or **Custom** if it isn’t listed. If you select a listed platform, the Console asks for its details, such as an API key, instead of the **OTLP endpoint URL**, **Request headers**, and **Traces endpoint URL**. |
   | **Name** | Optional. For example, “Acme’s observability platform.” |
   | **OTLP endpoint URL** | The base HTTPS URL of your observability platform’s OTLP/HTTP endpoint, with a hostname, not an IP address. It can have a path prefix, for example `https://gateway.example.com/otlp`. Don’t add `/v1/traces`, because the API adds it. If you set a **Traces endpoint URL**, the API uses that URL instead. |
   | **Request headers** | The headers that the API sends with each request, for example your observability platform’s API key header. Put credentials only in header values. After you save, the Console doesn’t show the values again. |
   | **Span content** | In the **Traces** section. **Metadata only** or **Full content**. See [how the content modes differ](https://platform.claude.com/docs/en/manage-claude/opentelemetry#choose-a-content-mode). |
   | **Workspaces** | The workspaces whose spans the destination receives: **All**, **Selected**, or **All except**. See [Choose workspaces for a destination](https://platform.claude.com/docs/en/manage-claude/opentelemetry/api#choose-workspaces-for-a-destination). |
   | **Traces endpoint URL** | Optional, under **Advanced** in the **Traces** section. The full URL of your observability platform’s traces endpoint, for example `https://gateway.example.com/custom/traces`. Set it when the platform receives traces at a URL other than the OTLP endpoint URL plus `/v1/traces`. It must have the same host as the OTLP endpoint URL. |
   | **Maximum content size in MB** | Optional, under **Advanced** in the **Traces** section when **Span content** is **Full content**. The most content that the API sends in each span. The Console fills it in based on the **Provider** you select. Change it to fit what your observability platform accepts. Leave it empty to send as much as the API allows. See [Content limits](https://platform.claude.com/docs/en/manage-claude/opentelemetry#content-limits). |

3. Click **Add destination** to save.

4. On the destination’s page, which opens after you save, click **Send test**. A message either confirms that the destination received the test span or explains how the delivery failed (see [Delivery errors](https://platform.claude.com/docs/en/manage-claude/opentelemetry/api#delivery-errors)).

5. Check that the `anthropic.test` span arrived in your observability platform.
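
The URL rules for the two endpoint fields can be sketched as a local check that works out where spans should arrive. The `check_url` and `traces_url` helpers are hypothetical. The API’s own validation might differ.

```python
import ipaddress
from typing import Optional
from urllib.parse import urlsplit


def check_url(url: str) -> str:
    """Hypothetical helper: return the hostname of an HTTPS URL on port 443."""
    parts = urlsplit(url)
    if parts.scheme != "https" or parts.port not in (None, 443):
        raise ValueError("use an HTTPS URL on port 443")
    if not parts.hostname:
        raise ValueError("the URL has no hostname")
    try:
        ipaddress.ip_address(parts.hostname)
    except ValueError:
        # Not an IP address, so treat it as a hostname.
        return parts.hostname
    raise ValueError("use a hostname, not an IP address")


def traces_url(endpoint_url: str, traces_endpoint_url: Optional[str] = None) -> str:
    """Hypothetical helper: return the URL that should receive the spans."""
    host = check_url(endpoint_url)
    if urlsplit(endpoint_url).path.rstrip("/").endswith("/v1/traces"):
        raise ValueError("don't add /v1/traces to the OTLP endpoint URL")
    if traces_endpoint_url is None:
        return endpoint_url + "/v1/traces"
    if check_url(traces_endpoint_url) != host:
        raise ValueError("both URLs must have the same host")
    return traces_endpoint_url


print(traces_url("https://gateway.example.com/otlp"))
# https://gateway.example.com/otlp/v1/traces
```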

### Admin API and CLI

To add a destination with the [Admin API](https://platform.claude.com/docs/en/manage-claude/admin-api), use admin credentials for your platform:

* **Claude API:** Sign in to the CLI as an admin, or use an [`org:admin` token](https://platform.claude.com/docs/en/manage-claude/wif-admin-api#workload-ci-and-automation) for a service account with the admin role. If a job rotates the credentials in a destination’s headers, have it send that token, not an API key. The API always refuses a Console Admin API key for changes to destinations, and by default it [refuses other API keys](https://platform.claude.com/docs/en/manage-claude/sensitive-actions#allow-api-keys) too. If the API refuses the key, the destination keeps the old credentials, and its deliveries fail once your observability platform revokes them.
* **Claude Platform on AWS:** Sign the requests with your AWS credentials and send them to `https://aws-external-anthropic.{region}.api.aws`, as in [Making requests](https://platform.claude.com/docs/en/build-with-claude/claude-platform-on-aws#making-requests). Your [IAM policy](https://platform.claude.com/docs/en/api/claude-platform-on-aws-iam-actions) determines who can manage destinations.
* **Claude Models on Google Cloud (Anthropic managed):** Use your Google Cloud credentials with the SDK, the CLI, or HTTP requests, as [Making requests on Google Cloud](https://platform.claude.com/docs/en/build-with-claude/claude-models-on-google-cloud/anthropic-managed#making-requests) describes. With the CLI, don’t sign in with `ant auth login`, and clear the CLI credentials that [Credential precedence](https://platform.claude.com/docs/en/build-with-claude/claude-models-on-google-cloud/anthropic-managed#credential-precedence) lists, such as `--profile` and `ANTHROPIC_API_KEY`. For HTTP requests, such as with cURL, use the base URL for organization-level routes, which ends in `/claudeOrganization/invoke`.

<CodeGroup>
  ```bash cURL
  # Sign in once as an admin, which opens a browser.
  ant auth login --admin --profile otel-setup

  curl --fail-with-body -sS "https://api.anthropic.com/v1/organizations/telemetry_destinations" \
    -H "authorization: Bearer $(ant auth print-credentials --profile otel-setup --access-token)" \
    -H "anthropic-version: 2026-10-21" \
    -H "content-type: application/json" \
    -d @- <<'JSON'
  {
    "endpoint_url": "https://gateway.example.com/otlp",
    "headers": {"authorization": "Bearer YOUR_OBSERVABILITY_API_KEY"},
    "traces": {"content_mode": "metadata_only"},
    "workspaces": {"type": "all"}
  }
  JSON
  ```

  ```bash CLI
  # Sign in once as an admin, which opens a browser.
  ant auth login --admin --profile otel-setup
  ant --profile otel-setup organization:telemetry-destinations create <<'YAML'
  endpoint_url: https://gateway.example.com/otlp
  headers:
    authorization: Bearer YOUR_OBSERVABILITY_API_KEY
  traces:
    content_mode: metadata_only
  workspaces:
    type: all
  YAML
  ```

  ```python Python
  import anthropic

  client = anthropic.Anthropic()

  destination = client.organization.telemetry_destinations.create(
      endpoint_url="https://gateway.example.com/otlp",
      headers={"authorization": "Bearer YOUR_OBSERVABILITY_API_KEY"},
      traces={"content_mode": "metadata_only"},
      workspaces={"type": "all"},
  )

  print(destination.id)
  ```

  ```typescript TypeScript
  import Anthropic from "@anthropic-ai/sdk";

  const client = new Anthropic();

  const destination = await client.organization.telemetryDestinations.create({
    endpoint_url: "https://gateway.example.com/otlp",
    headers: { authorization: "Bearer YOUR_OBSERVABILITY_API_KEY" },
    traces: { content_mode: "metadata_only" },
    workspaces: { type: "all" }
  });

  console.log(destination.id);
  ```

  ```csharp C#
  using Anthropic;
  using Anthropic.Models.Organization.TelemetryDestinations;

  AnthropicClient client = new();

  var destination = await client.Organization.TelemetryDestinations.Create(
      new()
      {
          EndpointUrl = "https://gateway.example.com/otlp",
          Headers = new Dictionary<string, string>
          {
              ["authorization"] = "Bearer YOUR_OBSERVABILITY_API_KEY",
          },
          Traces = new() { ContentMode = TelemetryDestinationContentMode.MetadataOnly },
          Workspaces = new TelemetryDestinationWorkspacesAllParams(),
      }
  );

  Console.WriteLine(destination.ID);
  ```

  ```go Go
  package main

  import (
  	"context"
  	"fmt"
  	"log"

  	"github.com/anthropics/anthropic-sdk-go/v2"
  )

  func main() {
  	client := anthropic.NewClient()

  	destination, err := client.Organization.TelemetryDestinations.New(
  		context.Background(),
  		anthropic.OrganizationTelemetryDestinationNewParams{
  			EndpointURL: "https://gateway.example.com/otlp",
  			Headers: map[string]string{
  				"authorization": "Bearer YOUR_OBSERVABILITY_API_KEY",
  			},
  			Traces: anthropic.TelemetryDestinationTracesParams{
  				ContentMode: anthropic.TelemetryDestinationContentModeMetadataOnly,
  			},
  			Workspaces: anthropic.TelemetryDestinationWorkspacesParamsUnion{
  				OfAll: &anthropic.TelemetryDestinationWorkspacesAllParams{},
  			},
  		},
  	)
  	if err != nil {
  		log.Fatal(err)
  	}

  	fmt.Println(destination.ID)
  }
  ```

  ```java Java
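  import com.anthropic.client.AnthropicClient;
  import com.anthropic.client.okhttp.AnthropicOkHttpClient;
  import com.anthropic.core.JsonValue;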
  import com.anthropic.models.organization.telemetrydestinations.TelemetryDestinationContentMode;
  import com.anthropic.models.organization.telemetrydestinations.TelemetryDestinationCreateParams;
  import com.anthropic.models.organization.telemetrydestinations.TelemetryDestinationTracesParams;
  import com.anthropic.models.organization.telemetrydestinations.TelemetryDestinationWorkspacesAllParams;

  void main() {
      AnthropicClient client = AnthropicOkHttpClient.fromEnv();

      var params = TelemetryDestinationCreateParams.builder()
          .endpointUrl("https://gateway.example.com/otlp")
          .headers(TelemetryDestinationCreateParams.DestinationHeaders.builder()
              .putAdditionalProperty("authorization", JsonValue.from("Bearer YOUR_OBSERVABILITY_API_KEY"))
              .build())
          .traces(TelemetryDestinationTracesParams.builder()
              .contentMode(TelemetryDestinationContentMode.METADATA_ONLY)
              .build())
          .workspaces(TelemetryDestinationWorkspacesAllParams.builder().build())
          .build();
      var destination = client.organization().telemetryDestinations().create(params);

      IO.println(destination.id());
  }
  ```

  ```php PHP
  use Anthropic\Client;

  $client = new Client();

  $destination = $client->organization->telemetryDestinations->create(
      endpointURL: 'https://gateway.example.com/otlp',
      headers: ['authorization' => 'Bearer YOUR_OBSERVABILITY_API_KEY'],
      traces: ['contentMode' => 'metadata_only'],
      workspaces: ['type' => 'all'],
  );

  echo "{$destination->id}\n";
  ```

  ```ruby Ruby
  require "anthropic"

  client = Anthropic::Client.new

  destination = client.organization.telemetry_destinations.create(
    endpoint_url: "https://gateway.example.com/otlp",
    headers: {authorization: "Bearer YOUR_OBSERVABILITY_API_KEY"},
    traces: {content_mode: :metadata_only},
    workspaces: {type: :all}
  )

  puts destination.id
  ```

  ```rust Rust
  // cargo add anthropic --features admin
  use anthropic::{
      Client,
      types::beta::organization::telemetry_destinations::{
          BetaTelemetryDestinationContentMode, BetaTelemetryDestinationTracesParams,
          BetaTelemetryDestinationWorkspacesParams, TelemetryDestinationCreateParams,
      },
  };

  #[tokio::main]
  async fn main() -> anthropic::Result<()> {
      let client = Client::from_env()?;

      let traces = BetaTelemetryDestinationTracesParams::new()
          .content_mode(BetaTelemetryDestinationContentMode::MetadataOnly);
      let params = TelemetryDestinationCreateParams::builder()
          .endpoint_url("https://gateway.example.com/otlp")
          .headers([("authorization", "Bearer YOUR_OBSERVABILITY_API_KEY")])
          .traces(traces)
          .workspaces(BetaTelemetryDestinationWorkspacesParams::all())
          .build();
      let destinations = client.beta().organization().telemetry_destinations();
      let destination = destinations.create(params).await?;

      println!("{}", destination.id);
      Ok(())
  }
  ```

  <CodeGroupItem>
    ```hcl Terraform
    variable "observability_api_key" {
      type      = string
      sensitive = true
      ephemeral = true
    }

    resource "anthropic_beta_telemetry_destination" "otel" {
      endpoint_url = "https://gateway.example.com/otlp"
      headers_wo = {
        authorization = "Bearer ${var.observability_api_key}"
      }
      # Increase to send changed headers
      headers_wo_version = 1
      traces = {
        content_mode = "metadata_only"
      }
      workspaces = {
        all = {}
      }
    }
    ```
  </CodeGroupItem>
</CodeGroup>

Signing in with `--profile` makes that profile the [active profile](https://platform.claude.com/docs/en/manage-claude/wif-reference#active-profile). SDK clients and `ant` commands that don’t name a profile then use it, unless `ANTHROPIC_API_KEY` is set. To switch back, run `ant profile activate` with the profile that was active before. The sign-in prints that profile’s name.

In the request, enter your observability platform’s endpoint URL and headers. To limit the content in each span, set `traces.max_content_bytes` (`Traces.MaxContentBytes` in C# and Go, `traces.maxContentBytes` in Java and PHP) to a size in bytes that your observability platform accepts (see [Content limits](https://platform.claude.com/docs/en/manage-claude/opentelemetry#content-limits)).

To list, test, change, or delete destinations, or to add or remove one workspace, use the other methods of the [telemetry destinations API](https://platform.claude.com/docs/en/api/beta/organization/telemetry_destinations).
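
The Console takes the content limit in MB, while `traces.max_content_bytes` takes bytes. This minimal sketch builds a request body and converts the limit. The `destination_body` helper is hypothetical, and it assumes that 1 MB is 1,000,000 bytes and that your platform expects a bearer token in the `authorization` header.

```python
from typing import Any, Dict, Optional

# Assumption: your observability platform counts 1 MB as 1,000,000 bytes.
BYTES_PER_MB = 1_000_000


def destination_body(
    endpoint_url: str,
    api_key: str,
    content_mode: str,
    max_content_mb: Optional[float] = None,
) -> Dict[str, Any]:
    """Hypothetical helper: build the body of a create request."""
    traces: Dict[str, Any] = {"content_mode": content_mode}
    if max_content_mb is not None:
        # Leave the field out entirely when no limit is given.
        traces["max_content_bytes"] = round(max_content_mb * BYTES_PER_MB)
    return {
        "endpoint_url": endpoint_url,
        # Assumption: bearer token auth. Credentials go only in header values.
        "headers": {"authorization": f"Bearer {api_key}"},
        "traces": traces,
        "workspaces": {"type": "all"},
    }
```

With the Python SDK, you can unpack the result into the create call, as in `client.organization.telemetry_destinations.create(**body)`.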

## 2. Choose workspaces for a destination

A destination receives the spans of the workspaces that it covers. Choose them when you add the destination. For **Workspaces**, select one of the following:

* **All:** Every workspace in the organization, including the [Default Workspace](https://platform.claude.com/docs/en/manage-claude/workspaces#how-workspaces-work) and workspaces created later.
* **Selected:** Only the workspaces that you select.
* **All except:** Like **All**, but without the workspaces that you select.

For **Selected** or **All except**, select the workspaces in the search box that appears under the options.

To change a destination’s workspaces later, open the [OpenTelemetry settings page](https://platform.claude.com/settings/opentelemetry) in the Console and check that the **Workspace** filter shows **All**. Then click the destination, change its **Workspaces** section, and click **Save**.

If you have the developer role in the organization and the Workspace Admin role in a workspace, you can add that workspace to a **Selected** destination or remove it. Set the **Workspace** filter to that workspace, then open the **More actions** menu in the destination’s row.

On Claude Platform on AWS, the Console has no Workspace Admin role. There, your [IAM policy](https://platform.claude.com/docs/en/api/claude-platform-on-aws-iam-actions) determines who can add a workspace to a destination or remove it. An Admin API request on Claude Platform on AWS can include only the workspaces of your AWS account in the Region that the request goes to.

The API sends spans to every enabled destination that covers the [workspace where the request or session runs](https://platform.claude.com/docs/en/manage-claude/workspaces#api-keys-and-resource-scoping).
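
This routing rule can be sketched as a filter over destinations. The `Destination` class, its fields, and the destination and workspace names are hypothetical, and the modes use the Console labels rather than API values.

```python
from dataclasses import dataclass
from typing import FrozenSet, List


@dataclass(frozen=True)
class Destination:
    """Hypothetical model of a destination, not an SDK type."""

    name: str
    mode: str  # Console label: "All", "Selected", or "All except"
    workspaces: FrozenSet[str] = frozenset()
    enabled: bool = True

    def covers(self, workspace: str) -> bool:
        if self.mode == "All":
            return True
        if self.mode == "Selected":
            return workspace in self.workspaces
        if self.mode == "All except":
            return workspace not in self.workspaces
        raise ValueError(f"unknown mode: {self.mode}")


def receivers(destinations: List[Destination], workspace: str) -> List[str]:
    """Return the names of the enabled destinations that cover the workspace."""
    return [d.name for d in destinations if d.enabled and d.covers(workspace)]


# Hypothetical destinations and workspace names.
destinations = [
    Destination("audit", "All"),
    Destination("prod-only", "Selected", frozenset({"prod"})),
    Destination("no-sandbox", "All except", frozenset({"sandbox"})),
    Destination("paused", "All", enabled=False),
]

print(receivers(destinations, "prod"))  # ['audit', 'prod-only', 'no-sandbox']
print(receivers(destinations, "sandbox"))  # ['audit']
```

A new workspace isn’t in any list, so **All** and **All except** destinations cover it and **Selected** destinations don’t.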

## 3. Check that spans arrive

1. In the Console, select a workspace that the destination covers and send a Messages API request in the [playground](https://platform.claude.com/playground). You can also send a Messages API request from your application or start a Managed Agents session in that workspace. To start a session, follow the steps in [Get started with Claude Managed Agents](https://platform.claude.com/docs/en/managed-agents/quickstart).
2. In the Console, on the [OpenTelemetry settings page](https://platform.claude.com/settings/opentelemetry), check that the **Delivery** column shows **Healthy** for the destination. This can take about a minute.
3. In your observability platform, filter on `service.name` = `claude-platform` to find the request’s spans.

If the column shows **Failing**, hover over it to see the last error. To find the likely cause, see [Delivery errors](https://platform.claude.com/docs/en/manage-claude/opentelemetry/api#delivery-errors).
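
If you can export received spans as OTLP JSON, for example from a Collector, you can apply the same `service.name` filter in code. This sketch assumes that `service.name` is a resource attribute, as the OpenTelemetry conventions define it. The `span_names` helper and the sample payload are hypothetical.

```python
from typing import Any, Dict, List


def span_names(payload: Dict[str, Any], service: str = "claude-platform") -> List[str]:
    """Hypothetical helper: list the span names that one service emitted."""
    names: List[str] = []
    for resource_spans in payload.get("resourceSpans", []):
        # Assumption: service.name is a string attribute on the resource.
        attributes = {
            item["key"]: item["value"].get("stringValue")
            for item in resource_spans.get("resource", {}).get("attributes", [])
        }
        if attributes.get("service.name") != service:
            continue
        for scope_spans in resource_spans.get("scopeSpans", []):
            names.extend(span["name"] for span in scope_spans.get("spans", []))
    return names


def sample_resource(service: str, span_name: str) -> Dict[str, Any]:
    """Build a trimmed, hypothetical OTLP JSON entry with one span."""
    attribute = {"key": "service.name", "value": {"stringValue": service}}
    return {
        "resource": {"attributes": [attribute]},
        "scopeSpans": [{"spans": [{"name": span_name}]}],
    }


payload = {
    "resourceSpans": [
        sample_resource("claude-platform", "example-api-span"),
        sample_resource("my-service", "summarize_issues"),
    ]
}

print(span_names(payload))  # ['example-api-span']
```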

## 4. Connect API spans to your own traces

By default, API spans appear in their own traces, separate from your application’s traces. Connect the two so that the API spans nest under your own spans.

The API reads each request’s trace context from the W3C [`traceparent` header](https://www.w3.org/TR/trace-context/). If the sampled flag in the header is off, the API doesn’t emit the request’s span or the spans under it.
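
To check whether an outgoing header has the sampled flag on, you can parse it yourself. This minimal sketch handles only version `00` of the header, where the sampled flag is the lowest bit of the last field. The `is_sampled` helper is hypothetical, and the IDs are sample values.

```python
import re

# Version 00 format: 00-<32 hex trace ID>-<16 hex parent span ID>-<2 hex flags>
TRACEPARENT = re.compile(r"00-([0-9a-f]{32})-([0-9a-f]{16})-([0-9a-f]{2})")


def is_sampled(traceparent: str) -> bool:
    """Hypothetical helper: return whether the sampled flag is on."""
    match = TRACEPARENT.fullmatch(traceparent)
    if match is None:
        raise ValueError("not a version 00 traceparent")
    trace_id, parent_id, flags = match.groups()
    # The W3C specification treats all-zero IDs as invalid.
    if int(trace_id, 16) == 0 or int(parent_id, 16) == 0:
        raise ValueError("the IDs must not be all zeros")
    # The flags are a bit field, so mask the sampled bit.
    return bool(int(flags, 16) & 0x01)


print(is_sampled("00-4bf92f3577b34da6a3ce929d0e0e4736-00f067aa0ba902b7-01"))  # True
print(is_sampled("00-4bf92f3577b34da6a3ce929d0e0e4736-00f067aa0ba902b7-00"))  # False
```

Masking the bit, instead of comparing the field with `01`, keeps the check correct when other flags are also set.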

<Tabs>
  <Tab title="With the Anthropic SDK">
    To connect the API spans, [set up SDK tracing](https://platform.claude.com/docs/en/manage-claude/opentelemetry/sdk) in your application and call the SDK from inside one of your own spans. Your span then contains the SDK span, which contains the API span. Send all of these spans to the same observability platform, so that it can show them as one trace. See the example traces of [a Messages API request](https://platform.claude.com/docs/en/manage-claude/opentelemetry#a-messages-api-request) and [a Managed Agents session](https://platform.claude.com/docs/en/manage-claude/opentelemetry#a-managed-agents-session).

    The following example sends a user message to a session inside your own span:

    <CodeGroup exclude="shell">
      ```python Python
      from opentelemetry import trace

      tracer = trace.get_tracer("my-service")

      # client is an Anthropic client, and session is an existing session.
      with tracer.start_as_current_span("summarize_issues"):
          client.beta.sessions.events.send(
              session.id,
              events=[
                  {
                      "type": "user.message",
                      "content": [{"type": "text", "text": "Summarize the open issues"}],
                  },
              ],
          )
      ```

      ```typescript TypeScript
      import { trace } from "@opentelemetry/api";

      const tracer = trace.getTracer("my-service");

      await tracer.startActiveSpan("summarize_issues", async (span) => {
        try {
          await client.beta.sessions.events.send(session.id, {
            events: [
              {
                type: "user.message",
                content: [{ type: "text", text: "Summarize the open issues" }]
              }
            ]
          });
        } finally {
          span.end();
        }
      });
      ```

      ```csharp C#
      using System.Diagnostics;
      // ...

      // Add this source to your tracer provider, next to com.anthropic.sdk.csharp*.
      var source = new ActivitySource("MyService");

      using (source.StartActivity("summarize_issues"))
      {
          // parameters holds a user.message event.
          await client.Beta.Sessions.Events.Send(session.ID, parameters);
      }
      ```

      ```go Go
      // Pass the context that has your span.
      ctx, span := otel.Tracer("my-service").Start(ctx, "summarize_issues")
      defer span.End()

      // params holds a user.message event.
      _, err := client.Beta.Sessions.Events.Send(ctx, session.ID, params)
      if err != nil {
      	span.RecordError(err)
      }
      ```

      ```java Java
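      import io.opentelemetry.api.GlobalOpenTelemetry;
      import io.opentelemetry.api.trace.Span;
      import io.opentelemetry.api.trace.Tracer;
      import io.opentelemetry.context.Scope;
      // ...

      Tracer tracer = GlobalOpenTelemetry.getTracer("my-service");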
      Span span = tracer.spanBuilder("summarize_issues").startSpan();

      try (Scope scope = span.makeCurrent()) {
          // params holds a user.message event.
          client.beta().sessions().events().send(session.id(), params);
      } finally {
          span.end();
      }
      ```

      ```php PHP
      use OpenTelemetry\API\Globals;

      $tracer = Globals::tracerProvider()->getTracer('my-service');
      $span = $tracer->spanBuilder('summarize_issues')->startSpan();
      $scope = $span->activate();

      try {
          $client->beta->sessions->events->send(
              $session->id,
              events: [
                  [
                      'type' => 'user.message',
                      'content' => [
                          ['type' => 'text', 'text' => 'Summarize the open issues'],
                      ],
                  ],
              ],
          );
      } finally {
          $scope->detach();
          $span->end();
      }
      ```

      ```ruby Ruby
      require "opentelemetry"

      tracer = OpenTelemetry.tracer_provider.tracer("my-service")

      tracer.in_span("summarize_issues") do
        client.beta.sessions.events.send_(
          session.id,
          events: [
            {
              type: "user.message",
              content: [{type: "text", text: "Summarize the open issues"}]
            }
          ]
        )
      end
      ```

      ```rust Rust
      use anthropic::{
          Client,
          types::beta::sessions::events::{
              BetaManagedAgentsEventParams, BetaManagedAgentsTextBlock, EventSendParams,
          },
      };
      use opentelemetry::{
          Context, global,
          trace::{FutureExt, TraceContextExt, Tracer},
      };

      #[tokio::main]
      async fn main() -> anthropic::Result<()> {
          // ...
          let text = BetaManagedAgentsTextBlock::new("Summarize the open issues");
          let params = EventSendParams::builder()
              .session_id(&session.id)
              .events([BetaManagedAgentsEventParams::user_message([text])])
              .build();

          let span = global::tracer("my-service").start("summarize_issues");
          let send = async { client.beta().sessions().events().send(params).await };
          send.with_context(Context::current_with_span(span)).await?;
          Ok(())
      }
      ```
    </CodeGroup>

    The SDK writes the `traceparent` header with your application’s propagator, and the sampled flag in it follows your sampler. If your application uses a propagator other than W3C trace context, such as B3, also add the W3C trace context propagator.
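
One way to add it is through the standard `OTEL_PROPAGATORS` environment variable. This sketch assumes that your application picks its propagators from that variable rather than setting them in code. The `with_trace_context` helper is hypothetical.

```python
import os


def with_trace_context(value: str) -> str:
    """Hypothetical helper: add tracecontext to a propagator list if missing."""
    names = [name.strip() for name in value.split(",") if name.strip()]
    if "tracecontext" not in names:
        names.append("tracecontext")
    return ",".join(names)


# Assumption: OpenTelemetry reads this variable at startup, so set it before
# importing OpenTelemetry. The fallback is the specification's default value.
os.environ["OTEL_PROPAGATORS"] = with_trace_context(
    os.environ.get("OTEL_PROPAGATORS", "tracecontext,baggage")
)

print(with_trace_context("b3"))  # b3,tracecontext
```

Keeping both propagators means that services that expect B3 headers still receive them, while the API receives `traceparent`.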
  </Tab>

  <Tab title="With other clients">
    Copy the current span’s trace context into the request headers, for example when you create a Managed Agents session or send a user message:

    <CodeGroup exclude="shell:CLI">
      ```bash cURL
      # TRACEPARENT is the traceparent of the active span in your own service,
      # for example 00-<trace-id>-<span-id>-01.
      curl -fsSL "https://api.anthropic.com/v1/sessions/$SESSION_ID/events" \
        -H "x-api-key: $ANTHROPIC_API_KEY" \
        -H "anthropic-version: 2026-10-21" \
        -H "anthropic-beta: managed-agents-2026-04-01" \
        -H "content-type: application/json" \
        -H "traceparent: $TRACEPARENT" \
        -d '{
          "events": [
            {
              "type": "user.message",
              "content": [{"type": "text", "text": "Summarize the open issues"}]
            }
          ]
        }'
      ```

      ```python Python
      import os
      import httpx2
      from opentelemetry.trace.propagation.tracecontext import TraceContextTextMapPropagator

      headers = {
          "x-api-key": os.environ["ANTHROPIC_API_KEY"],
          "anthropic-version": "2026-10-21",
          "anthropic-beta": "managed-agents-2026-04-01",
          "content-type": "application/json",
      }
      # Copy the active span's trace context into the request headers.
      TraceContextTextMapPropagator().inject(headers)

      httpx2.post(
          f"https://api.anthropic.com/v1/sessions/{os.environ['SESSION_ID']}/events",
          headers=headers,
          json={
              "events": [
                  {
                      "type": "user.message",
                      "content": [{"type": "text", "text": "Summarize the open issues"}],
                  },
              ],
          },
      )
      ```

      ```typescript TypeScript
      import { context, defaultTextMapSetter } from "@opentelemetry/api";
      import { W3CTraceContextPropagator } from "@opentelemetry/core";

      const headers: Record<string, string> = {
        "x-api-key": process.env.ANTHROPIC_API_KEY!,
        "anthropic-version": "2026-10-21",
        "anthropic-beta": "managed-agents-2026-04-01",
        "content-type": "application/json"
      };
      // Copy the active span's trace context into the request headers.
      new W3CTraceContextPropagator().inject(context.active(), headers, defaultTextMapSetter);

      await fetch(`https://api.anthropic.com/v1/sessions/${process.env.SESSION_ID}/events`, {
        method: "POST",
        headers,
        body: JSON.stringify({
          events: [
            {
              type: "user.message",
              content: [{ type: "text", text: "Summarize the open issues" }]
            }
          ]
        })
      });
      ```

      ```csharp C#
      using System.Diagnostics;
      using System.Net.Http.Json;
      using OpenTelemetry;
      using OpenTelemetry.Context.Propagation;

      using var httpClient = new HttpClient();
      using var request = new HttpRequestMessage(
          HttpMethod.Post,
          $"https://api.anthropic.com/v1/sessions/{Environment.GetEnvironmentVariable("SESSION_ID")}/events")
      {
          // JsonContent sets the content-type header.
          Content = JsonContent.Create(new
          {
              events = new[]
              {
                  new
                  {
                      type = "user.message",
                      content = new[] { new { type = "text", text = "Summarize the open issues" } },
                  },
              },
          }),
      };
      request.Headers.Add("x-api-key", Environment.GetEnvironmentVariable("ANTHROPIC_API_KEY"));
      request.Headers.Add("anthropic-version", "2026-10-21");
      request.Headers.Add("anthropic-beta", "managed-agents-2026-04-01");

      // Copy the active span's trace context into the request headers.
      new TraceContextPropagator().Inject(
          new PropagationContext(Activity.Current?.Context ?? default, Baggage.Current),
          request,
          (carrier, key, value) => carrier.Headers.Add(key, value));

      await httpClient.SendAsync(request);
      ```

      ```go Go
      import (
      	"context"
      	"net/http"
      	"os"
      	"strings"

      	"go.opentelemetry.io/otel/propagation"
      )

      func sendMessage(ctx context.Context) error {
      	body := strings.NewReader(`{
      		"events": [
      			{
      				"type": "user.message",
      				"content": [{"type": "text", "text": "Summarize the open issues"}]
      			}
      		]
      	}`)
      	req, err := http.NewRequestWithContext(ctx, http.MethodPost,
      		"https://api.anthropic.com/v1/sessions/"+os.Getenv("SESSION_ID")+"/events", body)
      	if err != nil {
      		return err
      	}
      	req.Header.Set("x-api-key", os.Getenv("ANTHROPIC_API_KEY"))
      	req.Header.Set("anthropic-version", "2026-10-21")
      	req.Header.Set("anthropic-beta", "managed-agents-2026-04-01")
      	req.Header.Set("content-type", "application/json")

      	// Copy the active span's trace context into the request headers.
      	propagation.TraceContext{}.Inject(ctx, propagation.HeaderCarrier(req.Header))

      	resp, err := http.DefaultClient.Do(req)
      	if err != nil {
      		return err
      	}
      	return resp.Body.Close()
      }
      ```

      ```java Java
      import io.opentelemetry.api.trace.propagation.W3CTraceContextPropagator;
      import io.opentelemetry.context.Context;
      import java.net.URI;
      import java.net.http.HttpClient;
      import java.net.http.HttpRequest;
      import java.net.http.HttpResponse;

      void main() throws Exception {
          var request = HttpRequest.newBuilder(URI.create(
                  "https://api.anthropic.com/v1/sessions/" + System.getenv("SESSION_ID") + "/events"))
              .header("x-api-key", System.getenv("ANTHROPIC_API_KEY"))
              .header("anthropic-version", "2026-10-21")
              .header("anthropic-beta", "managed-agents-2026-04-01")
              .header("content-type", "application/json")
              .POST(HttpRequest.BodyPublishers.ofString("""
                  {
                    "events": [
                      {
                        "type": "user.message",
                        "content": [{"type": "text", "text": "Summarize the open issues"}]
                      }
                    ]
                  }
                  """));

          // Copy the active span's trace context into the request headers.
          W3CTraceContextPropagator.getInstance()
              .inject(Context.current(), request, HttpRequest.Builder::header);

          HttpClient.newHttpClient().send(request.build(), HttpResponse.BodyHandlers.ofString());
      }
      ```

      ```php PHP
      use OpenTelemetry\API\Trace\Propagation\TraceContextPropagator;

      $headers = [
          'x-api-key' => getenv('ANTHROPIC_API_KEY'),
          'anthropic-version' => '2026-10-21',
          'anthropic-beta' => 'managed-agents-2026-04-01',
          'content-type' => 'application/json',
      ];
      // Copy the active span's trace context into the request headers.
      TraceContextPropagator::getInstance()->inject($headers);

      $ch = curl_init('https://api.anthropic.com/v1/sessions/' . getenv('SESSION_ID') . '/events');
      curl_setopt_array($ch, [
          CURLOPT_RETURNTRANSFER => true,
          CURLOPT_HTTPHEADER => array_map(
              static fn ($name, $value) => "$name: $value",
              array_keys($headers),
              $headers,
          ),
          CURLOPT_POSTFIELDS => json_encode([
              'events' => [
                  [
                      'type' => 'user.message',
                      'content' => [
                          ['type' => 'text', 'text' => 'Summarize the open issues'],
                      ],
                  ],
              ],
          ]),
      ]);
      curl_exec($ch);
      ```

      ```ruby Ruby
      require "json"
      require "net/http"
      require "opentelemetry"

      headers = {
        "x-api-key" => ENV.fetch("ANTHROPIC_API_KEY"),
        "anthropic-version" => "2026-10-21",
        "anthropic-beta" => "managed-agents-2026-04-01",
        "content-type" => "application/json"
      }
      # Copy the active span's trace context into the request headers.
      OpenTelemetry::Trace::Propagation::TraceContext.text_map_propagator.inject(headers)

      Net::HTTP.post(
        URI("https://api.anthropic.com/v1/sessions/#{ENV.fetch("SESSION_ID")}/events"),
        {
          events: [
            {
              type: "user.message",
              content: [{type: "text", text: "Summarize the open issues"}]
            }
          ]
        }.to_json,
        headers
      )
      ```

      ```rust Rust
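      // cargo add anyhow opentelemetry opentelemetry_sdk serde_json
      // cargo add reqwest --features json
      // cargo add tokio --features macros,rt-multi-thread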
      use std::{collections::HashMap, env};

      use opentelemetry::propagation::TextMapPropagator;
      use opentelemetry_sdk::propagation::TraceContextPropagator;
      use reqwest::header::HeaderMap;
      use serde_json::json;

      #[tokio::main]
      async fn main() -> anyhow::Result<()> {
          // Copy the active span's trace context into the request headers.
          let mut trace_headers = HashMap::new();
          TraceContextPropagator::new().inject(&mut trace_headers);

          let session_id = env::var("SESSION_ID")?;
          let url = format!("https://api.anthropic.com/v1/sessions/{session_id}/events");
          let body = json!({
              "events": [
                  {
                      "type": "user.message",
                      "content": [{ "type": "text", "text": "Summarize the open issues" }],
                  },
              ],
          });
          reqwest::Client::new()
              .post(url)
              .header("x-api-key", env::var("ANTHROPIC_API_KEY")?)
              .header("anthropic-version", "2026-10-21")
              .header("anthropic-beta", "managed-agents-2026-04-01")
              .headers(HeaderMap::try_from(&trace_headers)?)
              .json(&body)
              .send()
              .await?;
          Ok(())
      }
      ```
    </CodeGroup>
  </Tab>
</Tabs>

## Next steps

<CardGroup cols={2}>
  <Card title="Set up SDK tracing" icon="code-brackets" href="https://platform.claude.com/docs/en/manage-claude/opentelemetry/sdk">
    Trace your client's side of each request.
  </Card>

  <Card title="See example traces" icon="sitemap" href="https://platform.claude.com/docs/en/manage-claude/opentelemetry#example-traces-and-how-to-read-them">
    Follow a request from your client into the Claude API.
  </Card>
</CardGroup>

## Migrate from the beta

Requests that send the `anthropic-beta: telemetry-destinations-2026-08-11` header keep working, including those from the SDK and CLI versions released during the beta. Their responses keep the beta’s field names. To migrate, remove the header and use the new names:

| In the beta | Without the header |
| ----- | ----- |
| `delivery_health.last_error` | `delivery_health.traces.last_error` |
| `delivery_health.last_success_at` | `delivery_health.traces.last_success_at` |
| `delivery_health.last_error_at` | `delivery_health.traces.last_error_at` |
| `id` in the response to a delete request | `telemetry_destination_id` |
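
If your code must read both shapes while you migrate, you can accept either set of names. The following is a minimal sketch. It assumes that each dotted name in the table is a path of nested JSON objects and that you've already parsed the response into a dictionary. The function names are hypothetical.

```python
HEALTH_FIELDS = ("last_error", "last_success_at", "last_error_at")


def traces_health(destination: dict) -> dict:
    """Hypothetical helper: read trace delivery health from either shape."""
    # Assumption: each dotted name is a path of nested JSON objects.
    health = destination.get("delivery_health") or {}
    # Without the header, the fields are under "traces".
    # In the beta, they're directly under "delivery_health".
    source = health.get("traces", health) or {}
    return {name: source.get(name) for name in HEALTH_FIELDS}


def deleted_destination_id(response: dict) -> str:
    """Hypothetical helper: read the ID from a delete response of either shape."""
    if "telemetry_destination_id" in response:
        return response["telemetry_destination_id"]
    return response["id"]  # Beta name.
```

After every caller stops sending the beta header, you can remove the fallbacks.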

If you use the SDK or the CLI, upgrade it and move your calls out of `beta`. In the upgraded versions, the methods under `beta` remain but send no header, so they also return only the new names.

To migrate queries that read a compaction’s model or token usage from [`anthropic.compaction`](https://platform.claude.com/docs/en/api/opentelemetry/spans#anthropic-compaction) spans, use the [`anthropic.model_request`](https://platform.claude.com/docs/en/api/opentelemetry/spans#anthropic-model-request) spans under them.
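
As a sketch of the migrated query, the following code totals token usage for each compaction from the model request spans under it. The dictionary keys (`trace_id`, `span_id`, `parent_span_id`, `name`, `attributes`) and the function name are hypothetical. Replace them with the names that your platform uses.

```python
from collections import defaultdict

INPUT_TOKENS = "gen_ai.usage.input_tokens"


def compaction_input_tokens(spans: list) -> dict:
    """Hypothetical helper: map each compaction span to its input token total."""
    # Assumption: each span is a dict with the keys used below.
    # Keying by trace ID and span ID drops spans that arrived more than once.
    unique = {(s["trace_id"], s["span_id"]): s for s in spans}

    children = defaultdict(list)
    for span in unique.values():
        children[(span["trace_id"], span.get("parent_span_id"))].append(span)

    totals = {}
    for key, span in unique.items():
        if span["name"] != "anthropic.compaction":
            continue
        total, stack = 0, [span]
        # Walk all descendants, not only direct children.
        while stack:
            parent = stack.pop()
            for child in children[(parent["trace_id"], parent["span_id"])]:
                if child["name"] == "anthropic.model_request":
                    total += child.get("attributes", {}).get(INPUT_TOKENS, 0)
                stack.append(child)
        totals[key] = total
    return totals
```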

## Delivery and health

The following rules apply to the spans that the API sends to your destinations.

* **At least once:** A destination can receive the same span more than once. To remove duplicates, use the trace ID and span ID.
* **Best effort:** A span can be lost before delivery. The API can’t send a lost span again.
* **Compression:** The API compresses requests with gzip and sets the header `Content-Encoding: gzip`. If your endpoint answers a compressed request with a `400`, `406`, `415`, or `422` response, the API sends the same spans again right away without compression. It then usually sends that destination’s later requests without compression for about a day.
* **Retries:** The API retries a delivery later, a limited number of times, after any of these failures: a timeout; a connection, TLS, or DNS failure; an invalid address; or a `408`, `429`, or `5xx` response. It doesn’t retry other failures.
* **Source addresses:** On Claude Platform on AWS, the IP addresses that deliveries come from can change. Authenticate deliveries with a request header, not an IP allowlist.
* **Timeouts:** For each request, your endpoint must complete the TLS handshake within 5 seconds and send the response headers within 5 seconds. Each delivery times out after 10 seconds in total, including any resend.
* **User agent:** Each request has the header `User-Agent: Claude-Platform`.
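
If you run your own endpoint, three of these rules become code: authenticate with a request header, accept bodies with or without gzip, and remove duplicate spans. The following is a minimal sketch. The `x-otlp-token` header, the helper names, and the cache size are hypothetical, and decoding the OTLP payload itself is left out.

```python
import gzip
import hmac
from collections import OrderedDict

AUTH_HEADER = "x-otlp-token"  # Hypothetical header that you set on the destination.


def read_body(headers: dict, body: bytes, secret: str) -> bytes:
    """Hypothetical helper: authenticate a delivery and return its raw OTLP body."""
    headers = {name.lower(): value for name, value in headers.items()}
    sent = headers.get(AUTH_HEADER, "")
    # Compare in constant time so the check doesn't leak the secret.
    if not hmac.compare_digest(sent.encode(), secret.encode()):
        raise PermissionError("wrong authentication header")
    # A delivery can arrive with or without compression.
    if headers.get("content-encoding", "").strip().lower() == "gzip":
        return gzip.decompress(body)
    return body


class SpanDeduplicator:
    """Hypothetical helper: remember the most recently seen spans."""

    def __init__(self, capacity: int = 100_000):  # Hypothetical size.
        self._capacity = capacity
        self._seen = OrderedDict()

    def is_new(self, trace_id: str, span_id: str) -> bool:
        key = (trace_id, span_id)
        if key in self._seen:
            self._seen.move_to_end(key)
            return False
        self._seen[key] = None
        if len(self._seen) > self._capacity:
            self._seen.popitem(last=False)  # Forget the least recently seen span.
        return True
```

The bounded cache limits memory, but it can miss a duplicate that arrives after its key is evicted. To stay inside the timeouts, consider queuing the body and responding before you do slower processing.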

The **Delivery** column in the Console shows each destination’s state. The state can lag by up to a minute.

| Delivery state | Meaning |
| ----- | ----- |
| **Healthy** | The last delivery succeeded. |
| **Failing** | The last delivery failed. To see the error, hover over **Failing**. |
| **No data** | The API hasn’t tried a delivery yet. |
| **Disabled** | The destination doesn’t receive spans. To see why, hover over **Disabled**. |
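
To show a similar state in your own monitoring, you can compare the timestamps in `delivery_health.traces`. This sketch approximates the table and might not match how the Console computes the state. It assumes that the timestamps are RFC 3339 strings or null. The `enabled` parameter and the function names are hypothetical.

```python
from datetime import datetime
from typing import Optional


def parse_time(value: Optional[str]) -> Optional[datetime]:
    """Hypothetical helper. Assumption: timestamps are RFC 3339 strings or None."""
    if value is None:
        return None
    return datetime.fromisoformat(value.replace("Z", "+00:00"))


def delivery_state(enabled: bool, traces: dict) -> str:
    """Hypothetical helper: approximate the Delivery column."""
    # `enabled` is a hypothetical flag that you derive from the destination.
    if not enabled:
        return "Disabled"
    success = parse_time(traces.get("last_success_at"))
    error = parse_time(traces.get("last_error_at"))
    if success is None and error is None:
        return "No data"
    # The later timestamp shows how the last delivery ended.
    if error is None or (success is not None and success > error):
        return "Healthy"
    return "Failing"
```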

The API disables a destination when:

* The endpoint sends a `3xx` redirect.
* All deliveries fail for 24 hours.
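
To act before the 24 hours run out, you can estimate the time that a failing destination has left. This sketch counts from the last successful delivery, which is no later than the first failure, so the estimate errs on the early side. The function names and the alert margin are hypothetical.

```python
from datetime import datetime, timedelta

DISABLE_AFTER = timedelta(hours=24)


def time_left(last_success: datetime, now: datetime) -> timedelta:
    """Hypothetical helper: estimate the time until a failing destination is disabled."""
    # Count from the last successful delivery for an early estimate.
    return max(DISABLE_AFTER - (now - last_success), timedelta(0))


def should_alert(
    failing: bool,
    last_success: datetime,
    now: datetime,
    margin: timedelta = timedelta(hours=20),  # Hypothetical margin.
) -> bool:
    """Hypothetical helper: alert when a failing destination has little time left."""
    return failing and time_left(last_success, now) <= margin
```

With the default margin, the alert starts 4 hours after the last success.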

While a destination is disabled, the API drops its spans and doesn’t send them after you enable it again. To resume export:

1. Fix the cause.
2. On the [OpenTelemetry settings page](https://platform.claude.com/settings/opentelemetry) in the Console, click the destination while the **Workspace** filter shows **All**.
3. Check the fix with **Send test**.
4. Click **Enable**.

Export starts again within about a minute. Until the next delivery, the **Delivery** column can still show **Failing** with the old error.

To change a destination, open its page the same way, change its settings, and click **Save**. You can also click **Disable** or **Enable** there, or **Delete** in the **More actions** menu. Deliveries stop within about a minute after you disable or delete a destination.

If you change the host of the **OTLP endpoint URL**, enter the header values again. If the destination also has a **Traces endpoint URL**, change it to the same new host or clear it.
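
The rules for a host change can be sketched as a check that you run before you save. The rules apply to a change of the URL's host. The function names and the example URLs are hypothetical.

```python
from typing import Optional
from urllib.parse import urlsplit


def url_host(url: str) -> Optional[str]:
    """Hypothetical helper: return the hostname of an HTTPS URL."""
    return urlsplit(url).hostname


def steps_for_new_url(old_url: str, new_url: str, traces_url: Optional[str] = None) -> list:
    """Hypothetical helper: list the extra steps for a new OTLP endpoint URL."""
    # A change of host counts.
    new_host = url_host(new_url)
    if url_host(old_url) == new_host:
        return []  # The host is the same, so the rules don't apply.
    steps = ["Enter the header values again."]
    if traces_url and url_host(traces_url) != new_host:
        steps.append(f"Change the traces endpoint host to {new_host}, or clear it.")
    return steps


# Hypothetical URLs.
print(steps_for_new_url("https://old.example.com", "https://new.example.com"))
```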

### Email notifications

Your organization’s admins can get an email when someone adds a destination or changes where or what it sends. They can also get one when a destination’s deliveries keep failing or the API disables it.

## Limits

| Limit | Value |
| ----- | ----- |
| Destinations for each organization, including disabled ones | 10 |
| Workspaces that you select for a destination | 1,000 |
| Request headers for each destination | 20 |
| Length of a header name | 128 bytes |
| Length of a header value | 4,096 bytes |
| Length of all header names and values together | 16,384 bytes |
| Length of an endpoint URL | 2,048 characters |
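
If you generate destination settings in code, you can check the header and URL limits before you send them. Header lengths count bytes, and the combined limit covers names and values together. The function name is hypothetical.

```python
MAX_HEADERS = 20
MAX_NAME_BYTES = 128
MAX_VALUE_BYTES = 4_096
MAX_TOTAL_BYTES = 16_384
MAX_URL_CHARS = 2_048


def limit_errors(url: str, headers: dict) -> list:
    """Hypothetical helper: list the limits that these settings exceed."""
    errors = []
    if len(url) > MAX_URL_CHARS:  # Characters, not bytes.
        errors.append("endpoint URL is too long")
    if len(headers) > MAX_HEADERS:
        errors.append("too many headers")

    total = 0
    for name, value in headers.items():
        # Header lengths count bytes.
        name_bytes, value_bytes = len(name.encode()), len(value.encode())
        total += name_bytes + value_bytes
        if name_bytes > MAX_NAME_BYTES:
            errors.append(f"header name is too long: {name[:20]}")
        if value_bytes > MAX_VALUE_BYTES:
            errors.append(f"header value is too long: {name[:20]}")
    if total > MAX_TOTAL_BYTES:
        errors.append("header names and values are too long together")
    return errors
```

The combined limit is stricter than the single limits suggest: four values of 4,096 bytes already use all 16,384 bytes before the names count.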

## Troubleshooting

| Problem | What to check |
| ----- | ----- |
| No API spans | The workspace needs an enabled destination that covers it. See [Choose workspaces for a destination](https://platform.claude.com/docs/en/manage-claude/opentelemetry/api#choose-workspaces-for-a-destination). After a destination starts covering a workspace, spans from that workspace can take up to a minute to arrive. The API emits no span for a request whose `traceparent` header has the sampled flag off. |
| On the Claude API, a request to add, change, or delete a destination fails | Leave `ANTHROPIC_API_KEY` unset, because the SDK and the CLI send it instead of your sign-in or token. |
| The **Delivery** column shows **Failing** | Hover over it to see the last error. To find the likely cause, see [Delivery errors](https://platform.claude.com/docs/en/manage-claude/opentelemetry/api#delivery-errors). |
| The **Delivery** column shows **Disabled** | Hover over it to see why. For the reasons, see [when the API disables a destination](https://platform.claude.com/docs/en/manage-claude/opentelemetry/api#delivery-and-health). |
| Spans have no prompts or responses, but the destination is set to **Full content** | Your organization might have a HIPAA or FERPA data-handling restriction with Anthropic. See [Content modes](https://platform.claude.com/docs/en/manage-claude/opentelemetry#choose-a-content-mode). |
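
If you see no API spans, you can check the sampled flag in the `traceparent` header that your client sends. In the W3C format, the last field is a hex byte of flags, and its lowest bit is the sampled flag. This minimal sketch handles only version `00`, and the function name is hypothetical.

```python
import re

# Version 00 format: version-traceid-parentid-flags, all lowercase hex.
TRACEPARENT = re.compile(r"00-[0-9a-f]{32}-[0-9a-f]{16}-([0-9a-f]{2})")


def is_sampled(traceparent: str) -> bool:
    """Hypothetical helper: report whether the sampled flag is on."""
    match = TRACEPARENT.fullmatch(traceparent)
    if match is None:
        raise ValueError("not a version 00 traceparent")
    # Test the lowest bit, because other flag bits can also be set.
    return bool(int(match.group(1), 16) & 0x01)


print(is_sampled("00-4bf92f3577b34da6a3ce929d0e0e4736-00f067aa0ba902b7-00"))  # False
```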

### Delivery errors

When a delivery fails, the **Delivery** column shows **Failing**. Hover over it to see the error, then find the likely cause:

| Error | Likely cause |
| ----- | ----- |
| HTTP error (status 401) or HTTP error (status 403) | A wrong authentication header |
| HTTP error (status 404) | A wrong path in the **OTLP endpoint URL** or the **Traces endpoint URL** |
| Invalid address | The endpoint’s hostname doesn’t exist or doesn’t resolve to a public IP address |
| Temporary DNS failure | The DNS lookup of the endpoint’s hostname failed, for example because its DNS server returned an error |
| TLS failure | A TLS problem, for example with the endpoint’s certificate |
| Timeout | The endpoint didn’t respond in time. See [the delivery timeouts](https://platform.claude.com/docs/en/manage-claude/opentelemetry/api#delivery-and-health) |
| Connection failure | The API couldn’t connect to the endpoint |
| Redirect (status 3xx) | The endpoint redirected the request. The API doesn’t follow redirects, so use the URL it redirects to |
| HTTP error (status 408, 429, or 5xx) | The endpoint was overloaded, limited the rate of requests, or had an error |
| HTTP error (another 4xx status) | The endpoint refused the request, for example because of its size or format |
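
The status that your endpoint returns also decides what the API does next. This sketch combines the compression, retry, and redirect rules in [Delivery and health](https://platform.claude.com/docs/en/manage-claude/opentelemetry/api#delivery-and-health). It covers failed deliveries, and the function name and outcome labels are hypothetical.

```python
RESEND_UNCOMPRESSED = {400, 406, 415, 422}
RETRY_LATER = {408, 429}


def outcome(status: int, compressed: bool) -> str:
    """Hypothetical helper: summarize what follows a failed delivery's HTTP status."""
    if 300 <= status < 400:
        return "destination disabled"
    # These statuses cause a resend only when the request was compressed.
    if compressed and status in RESEND_UNCOMPRESSED:
        return "resent right away without compression"
    if status in RETRY_LATER or 500 <= status < 600:
        return "retried later"
    return "not retried"
```

For example, an overloaded endpoint that returns `429` or `503` gets the spans again later, but one that returns `403` doesn't.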

## Technical details

### Trace context for MCP servers

To put your MCP server’s spans under the API’s spans, use the W3C `traceparent` that the API sends in [`params._meta`](https://modelcontextprotocol.io/seps/414-request-meta) of requests such as `tools/call`. In a `tools/call` request, the `traceparent` references the [MCP client span](https://platform.claude.com/docs/en/api/opentelemetry/spans#mcp-client-spans).

This works for servers that you connect with the [Messages API’s MCP connector](https://platform.claude.com/docs/en/agents-and-tools/mcp-connector) or the [Managed Agents MCP connector](https://platform.claude.com/docs/en/managed-agents/mcp-connector). The API sends the `traceparent` when your request has a `traceparent` header or a destination receives its spans. If your header’s sampled flag is off, the API still sends the `traceparent` and keeps the flag. Your server can then tell whether to record its own spans.
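
The following sketch shows what a server does with that value, without an OpenTelemetry library: keep the trace ID, use the API's span as the parent, and record only when the sampled flag is on. It assumes that the value is at `params._meta.traceparent` in a parsed JSON-RPC message and uses version `00`. The function name and returned keys are hypothetical.

```python
import re
import secrets
from typing import Optional

TRACEPARENT = re.compile(r"00-([0-9a-f]{32})-([0-9a-f]{16})-([0-9a-f]{2})")


def child_span_context(message: dict) -> Optional[dict]:
    """Hypothetical helper: build the context for your server's span."""
    # Assumption: the value is at params._meta.traceparent.
    meta = (message.get("params") or {}).get("_meta") or {}
    match = TRACEPARENT.fullmatch(meta.get("traceparent", ""))
    if match is None:
        return None  # No usable parent, so start a new trace or skip tracing.
    trace_id, parent_id, flags = match.groups()
    if int(trace_id, 16) == 0 or int(parent_id, 16) == 0:
        return None  # All-zero IDs are invalid in the W3C format.
    return {
        "trace_id": trace_id,  # Same trace as the API's spans.
        "parent_span_id": parent_id,  # For tools/call, the MCP client span.
        "span_id": secrets.token_hex(8),  # New 8-byte ID for your span.
        "record": bool(int(flags, 16) & 0x01),  # Follow the sampled flag.
    }
```

In a real server, passing the `_meta` values to your OpenTelemetry library's W3C trace context propagator is usually simpler than parsing them yourself.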

## Availability

API tracing is available on every model. It’s eligible for zero data retention when the feature that produces the spans is eligible.

### API support

#### Claude API, [Claude Platform on AWS](https://platform.claude.com/docs/en/build-with-claude/claude-platform-on-aws), [Claude Models on Google Cloud (Anthropic managed)](https://platform.claude.com/docs/en/build-with-claude/claude-models-on-google-cloud/anthropic-managed)

| API | Status | Models |
| ----- | ----- | ----- |
| [Messages API](https://platform.claude.com/docs/en/build-with-claude/working-with-messages) | Available | [All models](https://platform.claude.com/docs/en/models/overview) |
| [Managed Agents](https://platform.claude.com/docs/en/managed-agents/overview) | Available | All models |

### Data handling

[Data handling overview](https://platform.claude.com/docs/en/manage-claude/api-and-data-retention#feature-eligibility)

| Item | Zero data retention | HIPAA |
| ----- | ----- | ----- |
| Status | Eligible (restrictions apply to [Covered Models](https://platform.claude.com/docs/en/manage-claude/api-and-data-retention#model-specific-data-retention-requirements)) | Not eligible |
| Details | Spans have the same ZDR eligibility as the feature that produces them. SDK spans go directly from your environment to your exporter. After delivery, the data is held by the service that you chose, outside Anthropic, under that service’s retention and access controls. | HIPAA organizations can export metadata. |

Applicable endpoints:

* `/v1/messages`

Claude Managed Agents isn’t eligible for zero data retention.
